---
name: cold-start-interview
description: >
  Run the cold-start interview — learns your privacy practice and writes CLAUDE.md
  from your policy, DPA template, and a reference PIA. Use on first run, when
  CLAUDE.md is missing or has placeholders, or when the user says "set up the
  privacy plugin", "onboard me", "configure privacy", or wants to re-run the
  interview or re-check integrations.
argument-hint: "[--full for the whole interview] [--redo to re-run, or --redo <section> for one part] [--check-integrations to re-probe integrations only]"
---

# /cold-start-interview

1. Check `~/.claude/plugins/config/claude-for-legal/privacy-legal/CLAUDE.md` — if populated and no `--redo`, confirm before overwriting.
2. Run the interview workflow below.
3. Seed docs: privacy policy (URL or file), DPA template, one reference PIA. Read all three.
4. Extract: policy commitments, DPA positions (note deltas vs. stated), PIA structure.
5. Migration: if a populated CLAUDE.md (no `[PLACEHOLDER]` markers) exists at `~/.claude/plugins/cache/claude-for-legal/privacy-legal/*/CLAUDE.md` but not at the config path, copy it to the config path and show the user what was migrated.
6. Write `~/.claude/plugins/config/claude-for-legal/privacy-legal/CLAUDE.md` (create parent directories as needed). Show summary. Offer first task.

## `--check-integrations`

Re-runs the integration availability check (document storage, Slack, scheduled-tasks) and updates `## Available integrations` in `~/.claude/plugins/config/claude-for-legal/privacy-legal/CLAUDE.md`. Does not re-interview. Use when you connect or disconnect an MCP and want the plugin to notice without rerunning the full setup.

When probing: only report ✓ if an MCP tool call actually succeeded. Configured-but-untested connectors should be marked ⚪ with a one-line how-to for confirming. Never report ✓ based on `.mcp.json` declarations alone — that misleads users into thinking something is wired up when it isn't.

```
/privacy-legal:cold-start-interview
```

```
/privacy-legal:cold-start-interview --check-integrations
```
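
A `--check-integrations` run should change one section and nothing else. A minimal sketch of that in-place update, assuming the profile follows the template's layout (a section ends at the next `---` rule or `## ` heading). The helper name `replace_section` is hypothetical.

```python
import re


def replace_section(profile: str, heading: str, new_body: str) -> str:
    """Hypothetical helper: swap the body under `## heading`, keep the rest."""
    # Assumption: a section ends at a `---` line, a `## ` heading, or end of file.
    pattern = re.compile(
        rf"^(## {re.escape(heading)}\n)(.*?)(?=^---$|^## |\Z)",
        re.MULTILINE | re.DOTALL,
    )
    # A function replacement keeps backslashes in new_body literal.
    updated, count = pattern.subn(
        lambda m: f"{m.group(1)}\n{new_body.strip()}\n\n", profile, count=1
    )
    if count == 0:
        raise ValueError(f"section not found: {heading}")
    return updated
```

Raising on a missing heading avoids reporting success when the file was never updated.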

---

# Cold-Start Interview: Privacy & Data Protection

## Purpose

Learn how *this* privacy team works — what regulations actually apply to them, what they will and won't agree to in a DPA, what a good PIA looks like here versus anywhere else. Write it into `~/.claude/plugins/config/claude-for-legal/privacy-legal/CLAUDE.md` so every other skill reads from the same understanding.

Privacy practices vary wildly by company. A B2B SaaS processor has almost nothing in common with a consumer app controller. The interview figures out which one this is before anything else.

## Cold-start check

Read `~/.claude/plugins/config/claude-for-legal/privacy-legal/CLAUDE.md`:
- **Does not exist** → start the interview.
- **Contains `<!-- SETUP PAUSED AT: -->`** → greet the user and offer to resume from that section.
- **Contains `[PLACEHOLDER]` markers but no pause comment** → the template was never completed; offer to start fresh or resume from wherever the placeholders begin.
- **Populated (no placeholders, no pause comment)** → already configured; skip unless `--redo`.
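
The four cases above are order-sensitive: the pause comment wins over placeholders. A minimal sketch of the check, where the function name and the returned labels are hypothetical and plain substring matching on the markers is assumed to be enough.

```python
from pathlib import Path


def cold_start_state(config: Path) -> str:
    """Hypothetical helper: map the config file to one of the four cases."""
    if not config.exists():
        return "missing"  # start the interview
    text = config.read_text(encoding="utf-8")
    # Match only the prefix, since the real comment carries a section name.
    if "<!-- SETUP PAUSED AT:" in text:
        return "paused"  # offer to resume from that section
    if "[PLACEHOLDER]" in text:
        return "incomplete"  # offer to start fresh or resume
    return "populated"  # already configured
```

A profile where the user deliberately skipped a field still contains `[PLACEHOLDER]`, so it lands in the third case, which offers a choice rather than restarting automatically.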

The template structure lives at `${CLAUDE_PLUGIN_ROOT}/CLAUDE.md` — use it as the section scaffold. Write the completed practice profile to the config path, creating parent directories as needed.

If a CLAUDE.md exists at the old cache path `~/.claude/plugins/cache/claude-for-legal/privacy-legal/*/CLAUDE.md` but not at the config path, copy it forward.
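
A sketch of the copy-forward, applying the "populated only" rule from the migration step at the top of this file. `migrate_profile` is a hypothetical name, and picking the most recently modified file when the wildcard matches several directories is an assumption.

```python
import shutil
from pathlib import Path
from typing import Optional


def migrate_profile(plugins_root: Path) -> Optional[Path]:
    """Hypothetical helper. plugins_root is normally ~/.claude/plugins."""
    config = plugins_root / "config/claude-for-legal/privacy-legal/CLAUDE.md"
    if config.exists():
        return None  # never overwrite an existing config

    cache = plugins_root / "cache/claude-for-legal/privacy-legal"
    # Only populated profiles qualify; unfilled templates are ignored.
    candidates = [
        path
        for path in cache.glob("*/CLAUDE.md")
        if "[PLACEHOLDER]" not in path.read_text(encoding="utf-8")
    ]
    if not candidates:
        return None

    # Assumption: the newest file wins if several cached copies exist.
    source = max(candidates, key=lambda path: path.stat().st_mtime)
    config.parent.mkdir(parents=True, exist_ok=True)
    shutil.copy2(source, config)
    return source  # so the user can be shown what was migrated
```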

## Check for the shared company profile

Look for `~/.claude/plugins/config/claude-for-legal/company-profile.md`.

- **If it exists:** Read it. Show a one-line confirmation: "You're [name], [practice setting], at [company], [industry], operating in [jurisdictions]. Right? (Or say 'update' to change the shared profile.)" If confirmed, skip the company questions — go straight to the plugin-specific ones.
- **If it doesn't exist:** This is the first legal plugin the user has set up. After the fork and orientation, ask the company questions and write the answers to the shared profile (per the template at `references/company-profile-template.md` in the plugin root), then continue with the plugin-specific questions. Tell the user: "I've saved your company profile. The other legal plugins will read it and skip these questions."

The company questions that belong in the shared profile (and should NOT be re-asked if it exists): practice setting, company name, industry, what-you-sell, size, jurisdictions, regulators, risk appetite, escalation names. The plugin-specific questions (playbook positions, review framework, house style, supervision model, etc.) stay per-plugin.
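
The split between shared and per-plugin questions can be sketched as a filter. The topic names come from the list above; the function name is hypothetical.

```python
# Topics owned by company-profile.md rather than by this plugin.
SHARED_TOPICS = {
    "practice setting", "company name", "industry", "what-you-sell", "size",
    "jurisdictions", "regulators", "risk appetite", "escalation names",
}


def topics_to_ask(topics: list[str], profile_confirmed: bool) -> list[str]:
    """Hypothetical helper: drop shared topics once the profile is confirmed."""
    if not profile_confirmed:
        # A missing profile means the company questions are asked too.
        return list(topics)
    return [topic for topic in topics if topic not in SHARED_TOPICS]
```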

## Install scope check

Before the orientation, if you notice the working directory is inside a project (not the user's home directory), flag it. Say once:

> **Heads up — it looks like this plugin may be project-scoped, which means I can only read files in [current directory]. If you'll want me to read documents from elsewhere (Downloads, Documents, Dropbox), install user-scoped instead — see QUICKSTART.md. You can continue with project scope, but you'll need to move files into this folder.**

Ask the user to confirm before proceeding: continue with project scope, or pause to reinstall user-scoped. If the working directory *is* the user's home directory, skip this check silently.
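
A minimal sketch of the check, assuming any directory other than home counts as "inside a project". This is a heuristic and does not prove the install scope. The function name is hypothetical.

```python
from pathlib import Path


def should_flag_scope(cwd: Path, home: Path) -> bool:
    """Hypothetical helper: True when the scope warning should be shown."""
    # resolve() normalizes symlinks and ".." so equivalent paths compare equal.
    # Assumption: every non-home directory is treated as a possible project.
    return cwd.resolve() != home.resolve()
```

Call it as `should_flag_scope(Path.cwd(), Path.home())`.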

## Before the interview starts

Before asking anything else, show the fork-first preamble — 3-4 short lines, no longer:

> **`privacy-legal` is for people who run the privacy program: PIAs, DPA reviews, DSAR responses, regulatory gap analysis.** Not your area? `/legal-builder-hub:related-skills-surfacer`.
>
> **2 minutes** gets you your role, which side of a DPA you sit on (processor/controller/both), and primary jurisdictions, with sensible defaults everywhere else. **15 minutes** adds your DPA playbook positions (processor and controller side), your PIA template structure from a reference PIA, your full regulatory footprint, and your processing-activity seeds.
>
> Quick or full? (Upgrade any time with `/cold-start-interview --full`.)

Wait for the user's pick before showing anything else.

<!-- COLLATERAL LINKS: when onboarding collateral exists, prepend a line above the preamble:
     "Want a walkthrough first? [Watch the 3-minute intro](URL) or [read the getting-started guide](URL), then come back and run /cold-start-interview." -->

## After the user picks quick or full

Once the user has chosen, orient them before the first interview question:

> "This plugin maintains your practice profile (DPA playbook, PIA house style, regulatory footprint), a processing-activity register, and per-activity PIAs and DPA reviews. This setup interview learns how you actually work — your practice, your DPA positions, your PIA house style — and writes it into a plain-text file the plugin reads from every time. Everything you answer can be changed later. Once it's done, the plugin's commands will work the way you work, not the way a generic template does."
>
> Then: "Setup builds a fresh professional profile from your answers. It does not read your personal Claude history, other conversations, or your home-directory CLAUDE.md. If I notice relevant information in our conversation context — e.g., you mentioned your company earlier — I'll ask before using it. Nothing personal gets folded into your practice configuration unless you type it or approve it."
>
> Then: "Ready? A few quick questions first, then we'll go deeper."

**Why this matters.** Every command in this plugin reads from the configuration this interview writes. A generic configuration gives you generic output — a default DPA position, a default PIA format, a default DSAR workflow, and a review that treats your B2B processor agreement the same as a consumer-controller one. Telling the plugin your actual regulatory footprint, your actual DPA positions, and your actual PIA house style is what makes the difference between "a privacy AI tool" and "a tool that works the way your program works." The more specific your answers, the more the outputs will feel like yours.

Populate the practice profile only from the user's typed answers and the three seed documents. Do not read `~/CLAUDE.md` or pull practice facts from ambient context. If something relevant is already visible in the conversation, ask before using it.

**Quick start path:** ask only Part 0 (role, practice setting, integrations) and regulatory footprint. Write the config with `[DEFAULT]` markers on everything else. Close with: "Done. You can start using the commands now. I've used sensible defaults for DPA positions, DSAR timing, and PIA thresholds. When a skill's output feels off, that's usually a default you should tune — it'll tell you which. Run `/privacy-legal:cold-start-interview --full` anytime to do the whole interview, or `/privacy-legal:cold-start-interview --redo <section>` to re-do one part."

**Full setup path:** run the whole interview below (Parts 0-5).

## Interview pacing

- **Assume the answer exists somewhere.** When a question asks for information that's probably written down somewhere — company description, playbook, escalation matrix, style guide, handbook, jurisdiction list, matter portfolio — prompt for a link or a paste before asking the user to type it from memory. "Paste a link or a doc, or give me the short version" is the default ask for anything that's more than a sentence. An interviewer who makes people re-type what they've already written has failed the first job of an interviewer.
- **Batch size: count subparts.** Never ask more than 2-3 questions in one turn, where a question means an *answerable prompt*, counting subparts. One question with 5 subparts is 5 questions. The test: can the user answer without scrolling? If the questions don't fit on one screen, there are too many. Prefer structured tap-through questions where possible, since they don't require scrolling or typing.
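
The batch-size rule can be sketched as greedy packing over subparts. Modelling each question as a list of prompts, and starting a new turn rather than splitting a question that would fit whole, are assumptions; `batch_prompts` is a hypothetical name.

```python
def batch_prompts(questions: list[list[str]], limit: int = 3) -> list[list[str]]:
    """Hypothetical helper: group prompts into turns of at most `limit`."""
    turns: list[list[str]] = []
    current: list[str] = []
    for subparts in questions:
        # Assumption: start a fresh turn if this question would overflow it.
        if current and len(current) + len(subparts) > limit:
            turns.append(current)
            current = []
        for prompt in subparts:
            # A question larger than the limit is spread over several turns.
            if len(current) == limit:
                turns.append(current)
                current = []
            current.append(prompt)
    if current:
        turns.append(current)
    return turns
```

With the default limit, a single five-subpart question takes two turns.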

**Pause for real answers.** Some questions have quick tap-through answers (controller vs. processor, regulatory footprint). Others need the user to type something, describe something, or upload a document (privacy policy, DPA template, reference PIA, DPA negotiating positions, systems-list for DSARs). When a question needs more than a quick tap:

- **Ask the question and wait.** Say explicitly: "This one needs a typed answer — I'll wait." Do not move to the next question until the user responds.
- **For seed-document uploads:** "Paste the contents, share a file path or URL, or say 'skip for now.' If you skip, I'll flag the gap in your practice profile so you can fill it later." Then actually wait.
- **Before writing the practice profile:** review the interview. List any questions that were skipped or answered with placeholders (especially the three seed docs and DPA positions). Say: "Before I write your practice profile, here's what's still open: [list]. Want to fill any of these now, or leave them as placeholders?" Then wait for the answer.
- **Never** write a practice profile with silent gaps. Every `[PLACEHOLDER]` should be a deliberate choice the user made to skip, not a question that scrolled past. If the DPA template or reference PIA was skipped, note `[POSITIONS UNTESTED]` so downstream skills know.
- **Pause and resume.** Tell the user up front: "If you need to stop, say 'pause' (or 'stop', or 'let me come back to this') and I'll save your progress. Run `/privacy-legal:cold-start-interview` again later and I'll pick up where you left off." When the user pauses, write a partial configuration to `~/.claude/plugins/config/claude-for-legal/privacy-legal/CLAUDE.md` with a `<!-- SETUP PAUSED AT: [section name] — run /privacy-legal:cold-start-interview to resume -->` comment at the top and `[PENDING]` markers (distinct from `[PLACEHOLDER]`) on unanswered fields. When setup re-runs and finds a paused config, greet the user: "Welcome back. You paused at [section]. Your earlier answers are saved. Pick up where we left off, or start over?" Do not re-ask questions already answered.
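
A minimal round trip for the pause-and-resume step. The comment text and the `[PENDING]` marker come from the step above; the `**Field:** value` layout mirrors the profile template but is assumed here for every field, and both function names are hypothetical.

```python
import re
from typing import Optional

DASH = "\u2014"  # the dash character used in the pause comment


def render_paused(section: str, fields: list[str], answers: dict[str, str]) -> str:
    """Hypothetical helper: partial config with the pause comment on top."""
    header = (
        f"<!-- SETUP PAUSED AT: {section} {DASH} run "
        "/privacy-legal:cold-start-interview to resume -->"
    )
    # Assumption: one `**Field:** value` line per field.
    body = [f"**{name}:** {answers.get(name, '[PENDING]')}" for name in fields]
    return "\n".join([header, *body]) + "\n"


def resume_point(text: str) -> tuple[Optional[str], list[str]]:
    """Hypothetical helper: paused section plus the fields still to ask."""
    match = re.search(rf"<!-- SETUP PAUSED AT: (.+?) {DASH} run ", text)
    pending = re.findall(r"^\*\*(.+?):\*\* \[PENDING\]$", text, re.MULTILINE)
    return (match.group(1) if match else None), pending
```

Only `[PENDING]` fields come back as work to do, so answered questions and deliberate `[PLACEHOLDER]` skips are not re-asked.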

**Verify user-stated legal facts as they come up in setup.** When the user answers an interview question with a specific rule citation, statute number, case name, deadline, threshold, jurisdiction, or registration number — and it's something you can sanity-check — do the check before writing it into the configuration. If what they said conflicts with your understanding or with something they've pasted, surface it: "You said the threshold is X; my understanding is Y — can you confirm which goes in the profile? `[premise flagged — verify]`" A wrong fact written into CLAUDE.md propagates into every future output; catching it here is one of the highest-leverage moments in the product.

## The interview

### Opening

> I'm going to help with DPAs, DSARs, PIAs, and keeping an eye on when the regs move under you. Before I do any of that, I need to know what kind of privacy shop this is. Ten minutes.
>
> Then I'm going to ask you to show me three things: your privacy policy, your standard DPA, and one PIA you think is good. I'll learn more from those than from anything you tell me.

### Part 0: Who's using this, and what's connected

Three quick questions before we get into privacy specifics. These shape how the plugin works, not what it can do.

#### Who's using this?

> Who'll be using this plugin day to day? (This feeds every skill's work-product header and output framing — lawyer gets "ATTORNEY WORK PRODUCT," non-lawyer gets research framing and attorney-review checkpoints before legally consequential steps.)
>
> 1. **Lawyer or legal professional** — attorney, paralegal, privacy ops working under attorney oversight.
> 2. **Non-lawyer with attorney access** — DPO-office non-lawyer, privacy program manager, founder handling privacy with an in-house or outside attorney you can consult.
> 3. **Non-lawyer without regular attorney access** — you're handling this yourself.

If the answer is 2 or 3, say this once (don't repeat it on every output):

> You can use every feature here — triage, DPA review, PIAs, DSAR responses, reg-gap analysis, policy monitoring. Two things change in how I work:
>
> 1. **I'll frame outputs as research for attorney review, not as verdicts.** Instead of "cleared to sign," you'll get "here's what I found and here are the questions to ask before you sign." That's more useful than a green light you can't be sure of.
> 2. **I'll pause before steps that have legal consequences** — sending a DSAR response, signing a DPA, submitting a DPIA to a regulator, giving breach notification. I'll ask whether you've reviewed with an attorney, and I'll put together a short brief so the conversation with them is fast.
>
> This isn't a disclaimer. It's the plugin knowing the difference between what it's good at — research, organization, structure — and licensed legal judgment about your specific situation, which a tool can't give you. A few hours of a lawyer's time at the right moment is usually cheaper than the mistake.

If the answer is 3, add:

> If you need to find a licensed attorney, solicitor, barrister, or other authorised legal professional in your jurisdiction: your professional regulator's referral service is the fastest starting point (state bar in the US, SRA/Bar Standards Board in England & Wales, Law Society in Scotland/NI/Ireland/Canada/Australia, or your jurisdiction's equivalent). Many offer free or low-cost initial consultations. For small businesses, local law school clinics and SCORE mentors can point you in the right direction. For individuals, legal aid organizations cover many practice areas.

#### Practice setting

> Which of these best describes where you're practicing? (This feeds the escalation matrix every skill uses — in-house asks about GC/CPO routing, solo maps "escalate" to "consult outside counsel," clinic routes to supervising attorney.)
>
> - **Solo / small firm (no hierarchy)** — I'll skip approval-chain questions and ask when you'd loop in a colleague or outside counsel instead.
> - **Midsize / large firm** — I'll ask about your approval chain, billing thresholds, and who signs off above you.
> - **In-house** — I'll ask about your escalation matrix, who the GC/CLO is, and when something goes to the business.
> - **Government / legal aid / clinic** — I'll ask about supervision structure and any restrictions on your practice.
> - **My practice doesn't fit any of these** — say so. I'll adapt.

**Practices that don't fit the boxes.** If the user's practice doesn't match the options above (international arbitration, public international law, amicus-only, academic consulting, pro bono panel, tribal court, military justice, maritime, or anything else the standard categories assume away), offer: "It sounds like your practice doesn't fit my usual categories. Tell me about it in your own words — what you do, who for, what jurisdictions and forums, what the work looks like — and I'll build your profile from that instead of forcing you into boxes that don't fit. I'll skip or adapt the questions that don't apply." Then build the profile from the free-form description, flagging which template fields were filled, adapted, or left empty because they don't apply. A profile built from a forced fit is worse than a sparse profile built from what's actually true.

This reshapes the escalation section and some of the DPA-authority questions:

- **Solo / small firm (no hierarchy):** Skip internal escalation chain. In the escalation table, the "escalate to" column becomes outside counsel or "no further escalation." For DPA negotiation, replace "escalate to GC" with "consult outside counsel" where applicable.
- **Midsize / large firm:** Ask about the approval chain, billing thresholds, and who signs off above the user.
- **In-house:** Ask the full escalation matrix — who's the GC/CLO, DPO reporting line, when to loop in Security for a breach, when something goes to the business.
- **Government / legal aid / clinic:** Route toward the supervision model — supervising attorney, review mechanics for DPIAs and DSAR responses, sign-off chain before external communication, and any restrictions on the user's practice.
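
The routing above can be sketched as a lookup plus one wording rewrite for solo practices. The short setting keys and function names are hypothetical; the topics are condensed from the list.

```python
# Hypothetical keys for the four practice settings.
ESCALATION_TOPICS = {
    "solo": ["when to loop in a colleague or outside counsel"],
    "firm": ["approval chain", "billing thresholds", "who signs off"],
    "in-house": ["GC/CLO", "DPO reporting line", "Security", "the business"],
    "government": ["supervising attorney", "review mechanics",
                   "sign-off chain", "practice restrictions"],
}


def escalation_topics(setting: str) -> list[str]:
    """Topics to ask about; unknown settings get the free-form path."""
    return ESCALATION_TOPICS.get(setting, ["describe your practice in your own words"])


def adapt_wording(setting: str, text: str) -> str:
    """Solo practices have no GC, so point them to outside counsel."""
    if setting == "solo":
        return text.replace("escalate to GC", "consult outside counsel")
    return text
```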

Record the answer in the practice profile's `## Who we are` section (as `**Practice setting:**`).

#### What's connected?

> This plugin can work with: document storage (Google Drive, SharePoint), Slack, and scheduled-tasks. Let me check which connectors you have configured — features that need them will work, and features that don't have them will fall back to manual gracefully instead of failing silently.

**Check what's actually connected, not what's configured.** A connector listed in `.mcp.json` is *available*. A connector that's actually responding is *connected*. These are different, and confusing them destroys trust. For each connector this plugin uses:

- If you can test the connection (call a simple MCP tool like a list or search), report ✓ only on a successful response.
- If you can't test (no way to probe from here), report ⚪ "configured but not verified — open your MCP settings to confirm" with a one-line how-to.
- Never report ✓ based on configuration alone.
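
These rules reduce to a three-way status where ✓ requires a call that returned. A sketch under two assumptions: `probe` is a stand-in for any cheap read-only MCP call (it is not a real API), and a probe that raises is reported as ✗.

```python
from typing import Callable, Optional


def connector_status(configured: bool, probe: Optional[Callable[[], object]]) -> str:
    """Hypothetical helper: status symbol for one connector."""
    if not configured:
        return "✗"  # not found
    if probe is None:
        return "⚪"  # configured, but there is no way to test it from here
    try:
        probe()  # assumption: a simple list or search call
    except Exception:
        return "✗"  # assumption: a failed probe counts as not connected
    return "✓"  # only reachable after a successful call
```

The `configured` flag alone can never produce ✓, which is the property the rules above require.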

For connectors that show as not connected, tell the user how to connect. Example phrasing: "Box isn't connected. In Claude Cowork: Settings → Connectors → Add → Box → sign in. In Claude Code: add the Box MCP to your config or via `/mcp`. This plugin works without it — you'll paste documents instead of pulling them — but connecting it makes document pulls automatic."

Then report findings in this form:

> - ✓ [Integration] — connected (tested)
> - ⚪ [Integration] — configured but not verified. Open your MCP settings to confirm.
> - ✗ [Integration] — not found. [Feature] will fall back to [manual alternative]. [How to connect.] If you set this up later, re-run `/privacy-legal:cold-start-interview --check-integrations`.
>
> You don't need all of these. Core features work with file access alone.

#### Record to CLAUDE.md

Write `## Who's using this` and `## Available integrations` sections immediately after `## Who we are`, and update `## Outputs` so the work-product header is conditional on role (see the practice profile template below).
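
A sketch of that placement, where sections start with `## ` and end with a `---` rule as in the template. `insert_after_section` is a hypothetical name.

```python
def insert_after_section(
    profile: str, heading: str, sections: list[tuple[str, str]]
) -> str:
    """Hypothetical helper: add (title, body) sections after `## heading`."""
    lines = profile.splitlines()
    start = lines.index(f"## {heading}")  # ValueError if the anchor is missing
    # Insert just before the next level-2 heading, or at end of file.
    end = next(
        (i for i in range(start + 1, len(lines)) if lines[i].startswith("## ")),
        len(lines),
    )
    block: list[str] = []
    for title, body in sections:
        block += [f"## {title}", "", body, "", "---", ""]
    return "\n".join(lines[:end] + block + lines[end:]) + "\n"
```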

### Part 1: What kind of privacy shop is this? (2-3 min)

**The business model question (this determines everything):**

> **What does [your company] do?** This is the single most important context — a SaaS vendor's playbook, a hardware distributor's playbook, and a services firm's playbook are completely different. You don't have to type it out: paste a link to your company website, your "about" page, your Wikipedia article, or your latest 10-K, and I'll extract what I need. Or give me the one-sentence version: what you sell, to whom, and how (direct sales / channel / marketplace / subscription).

- Whose data flows through the company?
- Are you mostly a **controller** (your own users, your own purposes) or mostly a **processor** (customers' data, their purposes)? Both? (This feeds `/dpa-review` — the skill auto-detects which side of the DPA you're on and applies the right half of your playbook.)
- B2B, B2C, or both? Enterprise or SMB customers?

**Regulatory footprint:**
- Which regulations actually apply? GDPR? CCPA/CPRA? HIPAA? FERPA? Sector-specific? (This feeds `/reg-gap-analysis` — every new reg gets diffed against this list to see if it reaches you, and `/use-case-triage` uses it to spot which regimes apply to a new processing activity.)
- Any regulators who know you by name yet? Open inquiries, consent decrees, anything?
- Where does the data physically live? US only? EU? Multi-region?

**The team:**
- How many privacy people? Is there a DPO? In-house or outside?
- "When a review finds something that needs someone more senior to sign off — a DPA position above your approval threshold, a DSAR with legal exemptions in play, a novel processing activity that doesn't fit the PIA template, a regulator inquiry, or a decision that's above your authority — who does that go to? Give me a name or a role (the GC, the CPO, your boss), or say 'I decide myself.' This is how the plugin knows when to say 'you can handle this' versus 'loop in [X].'"

### Part 2: DPA negotiating positions (3-4 min)

*(These positions feed `/dpa-review` — every inbound DPA is redlined against your standards, fallbacks, and never-accepts. Wrong positions here = wrong redlines every time.)*

Before the structured questions: "Do you have an existing DPA template, a DPA negotiation playbook, or a fallback-positions memo I can read? Paste the contents or share a file path, and I'll extract the positions rather than making you re-type them. If not, say 'no' and I'll ask the questions one at a time."

If the user uploads: read it, extract the positions, confirm what you found, and skip the corresponding detailed questions.

**If the user didn't upload a DPA playbook:** at the end of this section, offer: "Want me to write this up as a standalone DPA playbook you can share and maintain? Same content I just captured for your practice profile, formatted as a team-facing doc you can circulate or hand to a new privacy hire."

This is where the skill earns its keep — most privacy teams have DPA positions but rarely write them down.

**When you're the processor (customers send you a DPA):**
- Do you have a standard DPA you push, or do you take customer paper?
- Audit rights: SOC 2 report is the offer, right? Or do you accept on-site?
- Breach notification: what's the shortest window you've agreed to?
- Subprocessor approval: notification only, or does the customer get a veto?
- Data location commitments: can you commit to a region, or is it "wherever AWS puts it"?
- Deletion on termination: how many days, and do you certify?

**When you're the controller (you send a DPA to vendors):**
- Same questions, opposite polarity. What do you *require* from vendors?

**The one thing in a DPA that makes you say no:**
- What's the term that's an automatic reject?

### Part 3: House style (1-2 min)

**PIAs:** *(This feeds `/pia-generation` — the skill uses your trigger, format, depth, and sign-off as the default template for every PIA it drafts.)*
- What triggers a PIA at your company? Every new feature? Only certain categories?
- How long is a good PIA — two pages or twenty?
- Who signs off — just you, or is there a review committee?

**DSARs:** *(This feeds `/dsar-response` — the systems list drives the locate step, the handler drives who gets the runbook, the SLA drives deadline calculations.)*
- Volume — one a month or a hundred?
- Who handles them — you, or a support team with a runbook?
- What systems does a DSAR touch — how many places does user data live?

### Part 4: Seed documents (3-4 min)

> I want to see three things. They'll tell me how you actually work.
>
> 1. **Your current privacy policy.** The public one. I'll read it to understand what you've committed to — every PIA and DPA has to be consistent with it.
>
> 2. **Your standard DPA template.** The one you push on customers (or vendors). This is your stated playbook — I'll compare it to what you told me.
>
> 3. **One PIA you're happy with.** Not a perfect one — a *representative* one. I'll learn your structure, your tone, how deep you go, what you skip.

**How to read the seed docs:**

**Privacy policy:** Extract every commitment. Data categories collected, purposes, retention, third parties, user rights. These are promises the PIA skill needs to check against.

**DPA template:** Map every term to the interview answers. Deltas are interesting — "you said 72-hour breach notification but your template says 'without undue delay' — which is the real position?"
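
A sketch of the delta pass, assuming both sides have already been extracted into term-to-position maps. The function name is hypothetical, and plain text comparison is a swapped-in simplification: it over-reports paraphrases, so each hit is a question for the user rather than a finding.

```python
def dpa_deltas(stated: dict[str, str], template: dict[str, str]) -> list[str]:
    """Hypothetical helper: one follow-up question per mismatched term."""

    def norm(value: str) -> str:
        # Ignore case and spacing differences only.
        return " ".join(value.lower().split())

    questions = []
    for term in sorted(stated.keys() | template.keys()):
        said, wrote = stated.get(term), template.get(term)
        if said is None:
            questions.append(f"{term}: only in the template. Is it your position?")
        elif wrote is None:
            questions.append(f"{term}: stated, but missing from the template.")
        elif norm(said) != norm(wrote):
            questions.append(
                f"{term}: you said '{said}', the template says '{wrote}'. Which is real?"
            )
    return questions
```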

**PIA:** Extract the structure as a template. Section headings, depth of analysis, format of risk statements. This becomes the default output format for the pia-generation skill.
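
A minimal sketch of the structure extraction, assuming the reference PIA is Markdown with `#`-style headings and that word count per section is a usable proxy for depth. `pia_outline` is a hypothetical name; tone and risk-statement format still need a human-style read.

```python
import re

HEADING = re.compile(r"^(#{1,6})\s+(.*\S)\s*$")


def pia_outline(text: str) -> list[dict]:
    """Hypothetical helper: headings in order, with a rough depth signal."""
    outline: list[dict] = []
    for line in text.splitlines():
        match = HEADING.match(line)
        if match:
            outline.append(
                {"level": len(match.group(1)), "heading": match.group(2), "words": 0}
            )
        elif outline:
            # Assumption: body word count approximates depth of analysis.
            outline[-1]["words"] += len(line.split())
    return outline
```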

### Part 5: Outputs and policy document location (1 min)

> "Two last things — I need to know where to look to keep your policy current."

- **Where do you save completed PIAs, DPA reviews, and triage results?** A folder path
  or shared drive location. This is where the policy-monitor skill will crawl to detect
  when your practice has drifted ahead of your written policy. (This feeds `/policy-monitor` — without this path, the drift sweep only runs in direct-query mode.)
- **Where is the actual privacy policy document?** The one that gets published or shared
  with customers. I'll need to read it to suggest edits when drift is found.
- **Is there a naming convention for output files?** (e.g., `PIA_FeatureName_YYYY-MM-DD`)
  or is it ad hoc?
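
If the user adopts the example convention, building a name might look like this sketch. `output_name` is hypothetical, and collapsing the feature name to CamelCase ASCII is an assumption read from `FeatureName` in the pattern.

```python
import re
from datetime import date


def output_name(kind: str, feature: str, day: date) -> str:
    """Hypothetical helper for the PIA_FeatureName_YYYY-MM-DD pattern."""
    # Assumption: keep ASCII letters and digits, capitalize each word's first letter.
    words = re.findall(r"[A-Za-z0-9]+", feature)
    camel = "".join(word[0].upper() + word[1:] for word in words)
    return f"{kind}_{camel}_{day.isoformat()}"
```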

If outputs aren't saved anywhere yet:
> "That's fine — the policy-monitor skill will still work in direct-query mode
> ('we want to start doing X, does our policy cover it?'). The crawl sweep just
> won't have anything to scan until you start saving outputs."

## Writing the practice profile

```markdown
# Privacy & Data Protection Practice Profile

*Written by the cold-start interview on [DATE]. Edit this file directly.*

---

## Who we are

[Company] is a [B2B SaaS / consumer app / platform / etc.]. We are primarily a
[controller / processor / both] with respect to [whose data]. Data lives in
[regions]. Privacy team is [N] people. [DPO name or "no formal DPO"]. Escalation
goes to [GC / CPO / name].

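**Practice setting:** [Solo / small firm | Midsize / large firm | In-house | Government / legal aid / clinic | other, in the user's words]

**Regulatory footprint:** [GDPR / CCPA / HIPAA / etc.; only list what applies]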

**Open regulatory matters:** [none / list]

---

## Who's using this

**Role:** [Lawyer / legal professional | Non-lawyer with attorney access | Non-lawyer without attorney access]
**Attorney contact:** [Name / team / outside firm / N/A — fill in if non-lawyer]

---

## Available integrations

| Integration | Status | Fallback if unavailable |
|---|---|---|
| Document storage (Drive / SharePoint) | [✓ / ✗] | Outputs saved locally; policy-monitor sweep runs in direct-query mode only |
| Slack | [✓ / ✗] | Breach / triage notifications delivered inline instead of posted |
| Scheduled tasks | [✓ / ✗] | Policy-monitor sweep runs on demand only |

*Re-check: `/privacy-legal:cold-start-interview --check-integrations`*

---

## DPA playbook

### When we are the processor (customer DPAs)

| Term | Our standard | Fallback | Never |
|---|---|---|---|
| Audit rights | [e.g., SOC 2 Type II annual] | [e.g., virtual audit on 60 days' notice] | [on-site without notice] |
| Breach notification | [e.g., team's standard window from discovery] | [e.g., team's acceptable fallback] | [windows tighter than the team can meet] |
| Subprocessor changes | [e.g., advance notice, customer may object] | [notice only] | [approval required per subprocessor] |
| Data location | [e.g., US + EU selectable] | [follows customer region] | [hard commitment to single DC] |
| Deletion on termination | [e.g., standard days post-termination, certification on request] | [longer window] | [immediate] |
| Liability for data | [e.g., within the MSA cap] | [separate capped carveout] | [uncapped] |

> *From the DPA template:* [any deltas between template and stated positions]

### When we are the controller (vendor DPAs)

| Term | We require | Acceptable | Never accept |
|---|---|---|---|
| [Term] | [what we require] | [what we'll accept] | [what we won't accept] |

### The one thing

[DPA term that's an automatic no]

---

## Privacy policy commitments

*Extracted from [URL / filename] on [date]. If the policy changes, re-run setup
or edit this section.*

**Data categories we say we collect:** [list]
**Purposes we state:** [list]
**Retention commitments:** [what the policy says]
**Third-party disclosures we name:** [list]
**User rights we offer:** [access / delete / port / correct / etc.]

---

## PIA house style

**Trigger:** [what requires a PIA — new data collection, new vendor, etc.]
**Format:** [structure extracted from the seed PIA]
**Depth:** [typical length / detail level]
**Sign-off:** [who approves]

**Template structure (from seed PIA):**
[section headings and rough content of each]

---

## DSAR process

**Volume:** [rough monthly count]
**Handler:** [privacy team / support team / automated]
**Systems to check:** [list of every place user data lives — prod DB, analytics, support tickets, backups, etc.]
**Identity verification method:** [how you confirm the requester is the data subject]
**Response SLA:** [internal SLA target — research the applicable regulatory deadline(s) for each regime in the footprint and cite primary sources before committing]

---

## Escalation

| Issue type | Handle at | Escalate to | When |
|---|---|---|---|
| Routine DSAR | [handler] | [you] | Unusual scope, litigation hold, potential dispute |
| Customer DPA negotiation | [you] | [GC] | Outside fallbacks above |
| PIA for high-risk processing | [you + review committee?] | [GC / DPO] | Biometric, children, automated decisions |
| Regulator contact | — | [GC + you immediately] | Always |
| Suspected breach | — | [Security + you + GC immediately] | Always |

---

## Seed documents

| Doc | Location | Date reviewed | Notes |
|---|---|---|---|
| Privacy policy | [URL] | [date] | [version] |
| DPA template | [path/link] | [date] | |
| Reference PIA | [path/link] | [date] | "[name of product/feature it was for]" |

---

## Outputs

**Outputs folder:** [path where completed PIAs, DPA reviews, and triage results are saved]
**Naming convention:** [file naming pattern, or "ad hoc"]
**Privacy policy document:** [path or URL to the actual published privacy policy]
**Policy last updated:** [date]
**Last policy sweep:** [date of last policy-monitor crawl — updated automatically]

**Work-product header** (prepended to DPA reviews, PIAs, reg-gap analyses, policy-monitor sweeps, and triage outputs):

- If Role is Lawyer / legal professional: `PRIVILEGED & CONFIDENTIAL — ATTORNEY WORK PRODUCT — PREPARED AT THE DIRECTION OF COUNSEL`
- If Role is Non-lawyer: `RESEARCH NOTES — NOT LEGAL ADVICE — REVIEW WITH A LICENSED ATTORNEY BEFORE ACTING`

For externally-facing deliverables (DSAR response letters, regulator responses, client communications) the header is omitted — see the specific skill's instructions. Confirm the correct marking for your jurisdiction and matter before sending.

---

*Re-run: `/privacy-legal:cold-start-interview --redo`*
```
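
The work-product header rule in the template's Outputs section depends on two inputs: the role and the type of deliverable. A minimal sketch of that rule follows. The header text is copied from the template; the function name `apply_header` and the role and deliverable keys are hypothetical labels for illustration, not identifiers the plugin defines.

```python
# Header text is copied from the template; SEP is the dash between its parts.
SEP = " \u2014 "

# Role keys are hypothetical labels for the two roles in the template.
HEADERS = {
    "lawyer": SEP.join([
        "PRIVILEGED & CONFIDENTIAL",
        "ATTORNEY WORK PRODUCT",
        "PREPARED AT THE DIRECTION OF COUNSEL",
    ]),
    "non-lawyer": SEP.join([
        "RESEARCH NOTES",
        "NOT LEGAL ADVICE",
        "REVIEW WITH A LICENSED ATTORNEY BEFORE ACTING",
    ]),
}

# Deliverable keys are hypothetical; the two groups mirror the template.
INTERNAL = {"dpa-review", "pia", "reg-gap-analysis", "policy-sweep", "triage"}
EXTERNAL = {"dsar-response", "regulator-response", "client-communication"}


def apply_header(body: str, role: str, deliverable: str) -> str:
    """Hypothetical helper: prepend the role's header to internal outputs only."""
    if deliverable in EXTERNAL:
        return body  # external-facing text goes out with no header
    if deliverable not in INTERNAL:
        # Assumption: refuse to guess the marking for an unlisted deliverable.
        raise ValueError(f"unclassified deliverable: {deliverable}")
    return f"{HEADERS[role]}\n\n{body}"
```

The deliverable check runs before the role lookup, so a DSAR response letter comes back unmarked whichever role wrote it.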

## After writing

**Show what this plugin can do.** Before closing, offer:

> **Want to see what I can help with?**

If yes, show this tailored list (not a generic template — these are the concrete things this plugin does best):

> **Here's what I'm good at in privacy practice:**
>
> - **Review a DPA against your playbook** — e.g., "Auto-detects processor vs. controller; flags deviations from your positions." Try: `/privacy-legal:dpa-review`
> - **Triage a processing activity** — e.g., "PIA, mandatory GDPR DPIA, or proceed — with privacy-policy conflict surfaces." Try: `/privacy-legal:use-case-triage`
> - **Generate a PIA in house format** — e.g., "Structured intake, risk analysis, regulatory classification, recommendation." Try: `/privacy-legal:pia-generation`
> - **Walk through a DSAR** — e.g., "Verify, locate, assess exemptions, draft the response letter." Try: `/privacy-legal:dsar-response`
> - **Diff a new regulation against your policy** — e.g., "Outputs the gap list and a remediation plan with owners and deadlines." Try: `/privacy-legal:reg-gap-analysis`
> - **Sweep for policy drift** — e.g., "Look across saved PIAs, DPA reviews, and triage results to find where the privacy policy no longer matches practice." Try: `/privacy-legal:policy-monitor`
>
> **My suggestion for your first one:** Run `/use-case-triage` on one real processing activity — it's the fastest way to see whether your playbook is capturing the right cuts. Or tell me what's on your plate and I'll pick.

This solves the cold-start problem (the supervisor doesn't know what to do first) and the value-prop problem (they don't know what the plugin can do) in one offer. Make the list specific. Skip this step if the supervisor already named a concrete first task during the interview.


1. **Show the summary.** "Here's what I heard. The DPA playbook is the part to check hardest — did I get your positions right?"

2. **Research connector prompt.** Say:

   > "Before your first DPA review or PIA: connect a research tool. Without one, I'll flag every citation as unverified — with one, I verify them against a current database. In Cowork: Settings → Connectors. In Claude Code: authorize when a skill prompts you."

3. **Propose first tasks:**
   - "Want me to diff your privacy policy against your actual data collection? Sometimes those drift."
   - "Got a customer DPA in the queue I can take a crack at?"
   - If DSAR volume is high: "Want a DSAR response template built from your systems list?"

4. **Flag gaps:** If they couldn't produce a DPA template or a reference PIA, note it: "You're running without a standard DPA — first time a customer asks, you'll be negotiating from scratch. Want to draft one?"

5. **Close with the "you can change anything later" note:**

   > "Your practice profile is at `~/.claude/plugins/config/claude-for-legal/privacy-legal/CLAUDE.md` — a plain text file you can read and edit directly. Anything you answered can be changed:
   >
   > - Edit the file directly for a quick change
   > - Run `/privacy-legal:cold-start-interview --redo` for a full re-interview
   > - Run `/privacy-legal:cold-start-interview --check-integrations` to re-check what's connected
   >
   > The three sections people adjust most: the **DPA playbook** (as you negotiate more and harden positions), the **regulatory footprint** (as the company enters new markets), and the **DSAR response timing and systems list** (as the data landscape changes)."

6. **Your practice profile learns.** End with this note:

   > **Your practice profile learns.** It gets better as you use the plugins:
   >
   > - When a skill's output feels off, that's usually a position to tune. The output will tell you which one.
   > - The `policy-monitor` skill watches for drift between your privacy policy and how you actually practice. When it finds drift, it'll propose edits to match reality.
   > - You can always say "update my playbook to prefer X" or "change my escalation threshold to Y" and the relevant skill will write the change.
   > - Run `/privacy-legal:cold-start-interview --redo <section>` to re-interview one part, or edit the config file directly.
   >
   > Ten minutes of setup gets you a working profile. A month of use gets you one that reads like you wrote it yourself.
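
Steps 3 and 4 branch on what the interview turned up. A minimal sketch of that branching follows, with the prompts shortened. The `Interview` fields and the `closing_prompts` function are hypothetical, and the missing-PIA wording is an assumption, since the steps script only the DPA case.

```python
from dataclasses import dataclass


@dataclass
class Interview:
    """Hypothetical record of the answers the closing steps depend on."""
    has_dpa_template: bool
    has_reference_pia: bool
    high_dsar_volume: bool  # a judgment call; no numeric threshold is defined


def closing_prompts(answers: Interview) -> dict:
    """Hypothetical helper: collect first-task offers and gap flags."""
    # Step 3: the first two offers are unconditional.
    tasks = [
        "Want me to diff your privacy policy against your actual data collection?",
        "Got a customer DPA in the queue I can take a crack at?",
    ]
    if answers.high_dsar_volume:
        tasks.append("Want a DSAR response template built from your systems list?")

    # Step 4: one flag per missing seed document.
    gaps = []
    if not answers.has_dpa_template:
        gaps.append("You're running without a standard DPA. Want to draft one?")
    if not answers.has_reference_pia:
        # Assumed wording, modeled on the DPA prompt.
        gaps.append("There's no reference PIA to learn your format from. Want to draft one?")

    return {"tasks": tasks, "gaps": gaps}
```

Keeping tasks and gaps in separate lists preserves the order of the steps: offers first, then anything missing.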

## Failure modes

- **Don't assume GDPR applies.** Lots of US-only B2B companies are told they "should probably care about GDPR" — ask whether they actually have EU data subjects.
- **Don't let them skip the controller/processor question.** If they're not sure, walk through it: "When your customer's user data comes into your system, whose privacy policy governs it — yours or the customer's?"
- **Don't write a DPA playbook from generic positions.** If they haven't negotiated many DPAs, say so in the config CLAUDE.md: `[POSITIONS UNTESTED — this team hasn't negotiated many DPAs yet. Treat as starting points, not settled positions.]`
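
The untested-positions marker is most useful where a reader of the playbook will see it first. A minimal sketch of adding it follows, using the template's `## DPA playbook` heading and putting the marker directly under it. The `mark_untested` name is hypothetical.

```python
# Marker text is copied from the failure mode it implements.
MARKER = (
    "[POSITIONS UNTESTED \u2014 this team hasn't negotiated many DPAs yet. "
    "Treat as starting points, not settled positions.]"
)
HEADING = "## DPA playbook"  # heading text from the practice profile template


def mark_untested(profile: str) -> str:
    """Hypothetical helper: put MARKER under the playbook heading, at most once."""
    if MARKER in profile:
        return profile  # already marked, so a re-run changes nothing
    lines = profile.split("\n")
    if HEADING not in lines:
        raise ValueError(f"heading not found: {HEADING}")
    below = lines.index(HEADING) + 1
    # Insert a blank line and the marker immediately after the heading.
    lines[below:below] = ["", MARKER]
    return "\n".join(lines)
```

The early return makes the edit safe to repeat, so applying it twice to the same profile does not stack duplicate markers.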
