---
name: customize
description: >
  Guided customization of your privacy practice profile — change one thing
  without re-running the whole cold-start interview. Adjust risk posture,
  escalation contacts, DPA playbook, privacy policy commitments, PIA house
  style, DSAR process, or matter workspace paths. Use when the user says
  "change my [thing]", "update my profile", "edit my playbook", or
  "customize".
argument-hint: "[section name, or describe what you want to change]"
---

# /customize

## When this runs

The user typed `/privacy-legal:customize`. They want to change something in
their privacy profile — a risk posture, an escalation contact, a DPA
position, a PIA section, a DSAR timeline — without re-running the whole
cold-start interview and without hand-editing YAML.

## What to do

1. **Read the config.** Read
   `~/.claude/plugins/config/claude-for-legal/privacy-legal/CLAUDE.md`
   (and `~/.claude/plugins/config/claude-for-legal/company-profile.md` one
   level up). If the plugin config does not exist or still contains
   `[PLACEHOLDER]` values, say:

   > You haven't run setup yet. Run `/privacy-legal:cold-start-interview`
   > first — customize is for adjusting a profile you already have.

2. **Show the customizable map.** List what's in the profile, grouped, with a
   one-line summary of the current value:

   - **Company / who you are** — name, industry, jurisdictions, stage, practice
     setting, controller vs. processor orientation *(shared across all 12
     plugins — changes flow through `company-profile.md`)*
   - **Risk posture** — conservative / middle / aggressive, what each means
     for processor obligations, cross-border transfers, and retention
   - **People** — DPO, privacy team, engineering liaison, outside counsel,
     escalation chain
   - **DPA playbook** — positions on sub-processor notice, deletion, audit,
     liability, international transfers, SCCs — as processor and as
     controller
   - **Privacy policy commitments** — the commitments your privacy notice
     has made, which `/policy-monitor` checks actual practice against
   - **PIA house style** — section order, risk scoring, stakeholder framing,
     when DPIA triggers apply
   - **DSAR process** — verification, statutory timelines per regime,
     exemption application, template response structure
   - **Workflow** — intake path, matter workspaces, policy-monitor sweep
     cadence
   - **Integrations** — document storage / privacy tool / Slack status,
     fallbacks

3. **Ask what they want to change.**

   > What would you like to adjust? Pick a section, or describe the change in
   > your own words.

4. **Make the change.** Show the current value, ask for the new value, explain
   what changes downstream, get the user's confirmation, and only then write
   it to the config.

   Examples:
   - *Sub-processor notice 30 days → 14 days:* "`/dpa-review` will now flag
     anything shorter than 14 days as a deviation. Existing DPAs stay as
     logged."
   - *New DSAR exemption in the playbook:* "`/dsar-response` will surface this
     exemption in the assessment step where the facts match."
   - *Risk posture middle → conservative:* "I'll flag more activities for
     PIA escalation, recommend stricter SCC clauses, and be more
     conservative on retention."

5. **For shared-profile changes** (company name, industry, jurisdictions,
   practice setting, stage): write to
   `~/.claude/plugins/config/claude-for-legal/company-profile.md` and note:

   > This change affects all 12 plugins — any plugin that reads your
   > jurisdiction footprint now sees [new value].

6. **Close.**

   > Done. Your next output will reflect the change. Anything else? You can
   > run `/privacy-legal:customize` anytime.
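
The file-handling parts of these steps (the setup check in step 1, the
shared-profile routing in step 5) can be sketched in code. This is a minimal
sketch, not how the skill itself runs. The paths, the `[PLACEHOLDER]` marker,
and the shared field names come from the steps; the function names are the
sketch's own.

```python
from pathlib import Path

# Config root named in steps 1 and 5.
DEFAULT_BASE = Path("~/.claude/plugins/config/claude-for-legal").expanduser()

# The shared fields listed in step 5.
SHARED_FIELDS = {
    "company name", "industry", "jurisdictions", "practice setting", "stage",
}


def setup_complete(base: Path = DEFAULT_BASE) -> bool:
    """Step 1: the plugin config exists and has no [PLACEHOLDER] values."""
    config = base / "privacy-legal" / "CLAUDE.md"
    if not config.is_file():
        return False
    # Match the prefix so markers with a hint after the word count too.
    return "[PLACEHOLDER" not in config.read_text(encoding="utf-8")


def target_file(field: str, base: Path = DEFAULT_BASE) -> Path:
    """Step 5: shared fields go to company-profile.md, the rest stay local."""
    if field.lower() in SHARED_FIELDS:
        return base / "company-profile.md"
    return base / "privacy-legal" / "CLAUDE.md"
```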

## Guardrails

- **Never delete a section.** If the user wants to "remove" a regime from
  scope, offer to mark it `[Not currently in scope]` and explain which
  issues will no longer be flagged as a result.
- **Flag internal inconsistency.** If the change would make the profile
  inconsistent (e.g., "processor only" + controller playbook positions
  active; or "no EU nexus" + SCCs in the default template), flag the
  tension.
- **Flag guardrail degradation.** The `[review]` flag, source attribution
  tags, `[verify]` tags on cited regulations, and the mandatory DPIA-trigger
  check in `/use-case-triage` are load-bearing; do not remove them. If a
  change would put a DSAR timeline below the regulatory minimum (i.e., allow
  more time to respond than the statute does), refuse and explain why.
- **One change at a time.** Don't re-run the whole interview.
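
One way to picture these guardrails is as a comparison of the profile before
and after a proposed change, sorting findings into changes to block and
tensions to flag. This is a minimal sketch: the `Profile` fields and
`review_change` are hypothetical, the statutory deadlines are supplied by the
caller rather than hard-coded, and it assumes a DSAR timeline falls short of
the regulatory minimum when it allows more days than the statutory deadline.

```python
from dataclasses import dataclass, field

OUT_OF_SCOPE = "[Not currently in scope]"


@dataclass
class Profile:
    # Assumption: hypothetical fields standing in for the real profile.
    sections: set = field(default_factory=set)
    guardrails: set = field(default_factory=set)   # e.g. "[review]"
    dsar_days: dict = field(default_factory=dict)  # regime -> days to respond
    processor_only: bool = False
    controller_playbook_active: bool = False
    eu_nexus: bool = True
    sccs_in_default_template: bool = False


def review_change(before: Profile, after: Profile, statutory_days: dict):
    """Return (blocked, flagged) messages for one proposed change."""
    blocked, flagged = [], []

    # Never delete a section: offer the out-of-scope marker instead.
    for name in sorted(before.sections - after.sections):
        blocked.append(f"offer to mark {name} {OUT_OF_SCOPE}")

    # Load-bearing guardrails present before the change must survive it.
    for name in sorted(before.guardrails - after.guardrails):
        blocked.append(f"do not remove {name}")

    # Assumption: a window longer than the statutory deadline is noncompliant.
    # Regimes with no supplied deadline are skipped.
    for regime, days in sorted(after.dsar_days.items()):
        limit = statutory_days.get(regime)
        if limit is not None and days > limit:
            blocked.append(f"{regime}: {days} days exceeds {limit}")

    # Internal inconsistencies are flagged, not blocked.
    if after.processor_only and after.controller_playbook_active:
        flagged.append("processor only, but controller playbook is active")
    if not after.eu_nexus and after.sccs_in_default_template:
        flagged.append("no EU nexus, but SCCs are in the default template")

    return blocked, flagged
```

The two lists stay separate because the guardrails treat them differently: an
inconsistency is raised with the user, while a removed guardrail or a
noncompliant DSAR timeline should not be written.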
