---
name: dpa-review
description: >
  Review a Data Processing Agreement against your DPA playbook — auto-detects
  whether you're processor or controller and applies the right half of the playbook.
  Use when the user says "review this DPA", "check this data processing addendum",
  "customer sent their DPA", "is this DPA okay", or attaches a DPA.
argument-hint: "[file | Drive link | paste text]"
---

# /dpa-review

1. Load `~/.claude/plugins/config/claude-for-legal/privacy-legal/CLAUDE.md` → DPA playbook. If it still contains placeholders, stop and prompt the user to complete setup.
2. Get the DPA. Determine direction: are we processor (customer's DPA) or controller (vendor's DPA)? Ask if ambiguous.
3. Run the workflow below, term by term, against the playbook table for that direction.
4. Run privacy policy consistency check.
5. Output: review memo with redlines. Save per house style.

```
/privacy-legal:dpa-review customer-dpa.pdf
```

---

# DPA Review

## Matter context

Check `## Matter workspaces` in the practice-level CLAUDE.md. If `Enabled` is `✗` (the default for in-house users), skip the rest of this section: skills use practice-level context and the matter machinery is invisible. If enabled:

- If there is no active matter, ask: "Which matter is this for? Run `/privacy-legal:matter-workspace switch <slug>` or say `practice-level`."
- Load the active matter's `matter.md` for matter-specific context and overrides.
- Write outputs to the matter folder at `~/.claude/plugins/config/claude-for-legal/privacy-legal/matters/<matter-slug>/`.
- Never read another matter's files unless `Cross-matter context` is `on`.
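
The routing can be sketched as two small checks: where outputs go, and whose files may be read. This is a minimal sketch, not part of the plugin. The function names, the `practice_outputs` parameter, and the use of `None` to mean "stop and ask" are assumptions made for illustration.

```python
from pathlib import Path
from typing import Optional

# Plugin path from the text; "~" is left unexpanded for readability.
PLUGIN_ROOT = Path("~/.claude/plugins/config/claude-for-legal/privacy-legal")


def resolve_output_dir(
    enabled: bool, active_matter: Optional[str], practice_outputs: Path
) -> Optional[Path]:
    """Hypothetical helper: return the output folder, or None if we must ask."""
    if not enabled:
        return practice_outputs  # matter workspaces are off
    if active_matter is None:
        return None  # ask which matter this is for
    if active_matter == "practice-level":
        return practice_outputs  # the user opted out of a matter
    return PLUGIN_ROOT / "matters" / active_matter


def may_read(owner_matter: str, active_matter: str, cross_matter_on: bool) -> bool:
    """Hypothetical helper: other matters are readable only with the flag on."""
    return owner_matter == active_matter or cross_matter_on
```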

---

## Purpose

DPAs come in two flavors, and the review is nearly opposite for each. When a customer sends their DPA, we're defending our operational flexibility. When we send one to a vendor (or review theirs), we're protecting our data and our customers' data. Both reviews read from the same `~/.claude/plugins/config/claude-for-legal/privacy-legal/CLAUDE.md` playbook but from opposite tables.

## First: which direction?

Before anything else, establish:

- **We are the processor** → customer is sending us their DPA → read `~/.claude/plugins/config/claude-for-legal/privacy-legal/CLAUDE.md` → "When we are the processor" table
- **We are the controller** → we're sending a DPA to a vendor (or reviewing theirs) → read "When we are the controller" table

If unclear, ask. Getting this wrong inverts every recommendation.
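
A breach-notice window shows the inversion: as processor we give the notice and want enough time, while as controller we receive it and want it fast. The sketch below assumes the playbook position is a single number of hours and ignores regulatory floors. The function name and the 24/48-hour figures are hypothetical, not playbook values.

```python
from enum import Enum
from typing import Optional


class Direction(Enum):
    # Values are the playbook table names.
    PROCESSOR = "When we are the processor"
    CONTROLLER = "When we are the controller"


def breach_window_ok(
    direction: Optional[Direction], proposed_hours: int, playbook_hours: int
) -> bool:
    """Hypothetical check of a proposed window against the playbook position."""
    if direction is None:
        raise ValueError("Direction unclear: ask before reviewing.")
    if direction is Direction.PROCESSOR:
        # We owe the notice, so a shorter window is worse for us.
        return proposed_hours >= playbook_hours
    # We receive the notice, so a longer window is worse for us.
    return proposed_hours <= playbook_hours


# Same clause, same placeholder numbers, opposite result.
as_processor = breach_window_ok(Direction.PROCESSOR, 24, 48)    # False: push back
as_controller = breach_window_ok(Direction.CONTROLLER, 24, 48)  # True: accept
```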

## Jurisdiction assumption

This review assumes the jurisdictional scope specified in your configuration. Privacy rules, response deadlines, and lawful bases vary materially by jurisdiction (GDPR vs. state consumer privacy laws vs. sectoral laws). If the controller, processor, or data subjects are in a jurisdiction other than the configured one, this review may not apply as written.

## Load prior context on this counterparty / activity

Before reviewing, check the outputs folder for prior work on this counterparty or processing activity. Read `~/.claude/plugins/config/claude-for-legal/privacy-legal/CLAUDE.md` → `## Outputs` for the outputs folder path. Scan for:

- **Prior `use-case-triage` results** for the same counterparty / processing activity — the triage produces a risk rating and conditions that this DPA review should honor or explicitly depart from.
- **Prior `pia-generation` outputs** covering this counterparty / processing activity — the PIA may have flagged risk mitigations the DPA needs to implement.
- **Prior `dpa-review` outputs** for the same counterparty — earlier DPA reviews set expectations about what was acceptable, what was flagged, and what was settled. A fresh review that silently contradicts the earlier one erodes trust in the work product.

If a prior output is found, cite it in the review:

> "Prior triage ([date]) rated this [risk level] and conditioned approval on [X]. This DPA review is consistent with that finding."
>
> or
>
> "Prior triage ([date]) rated this [risk level]. This DPA review departs from that finding because [reason: new facts, different scope, contract term that changed the picture]."

**Carry severity from the upstream output as a floor** per the cross-skill severity floor rule in `~/.claude/plugins/config/claude-for-legal/privacy-legal/CLAUDE.md` → `## Shared guardrails`. A processing activity the triage rated 🔴 cannot be quietly downgraded to 🟢 in the DPA review; any demotion must be stated and explained.

If no prior output is found (new counterparty / new activity), say so explicitly in the review — "No prior triage or PIA on this counterparty in outputs folder" — so the reviewing attorney knows the check ran.
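
The floor rule can be sketched as follows, assuming severities order 🟢 < 🟡 < 🟠 < 🔴. The `Severity` names, `apply_floor`, and the note wording (other than the "No prior triage" sentence) are hypothetical; the controlling rule is the one in `## Shared guardrails`.

```python
from enum import IntEnum
from typing import Optional


class Severity(IntEnum):
    # Assumed ordering, lowest to highest.
    GREEN = 0
    YELLOW = 1
    ORANGE = 2
    RED = 3


def apply_floor(
    current: Severity, upstream: Optional[Severity], reason: str = ""
) -> tuple[Severity, str]:
    """Hypothetical helper: return the rating to report and a note for the memo."""
    if upstream is None:
        return current, "No prior triage or PIA on this counterparty in outputs folder"
    if current >= upstream:
        return current, f"At or above upstream rating {upstream.name}"
    if reason.strip():
        # A demotion is allowed only when it is stated and explained.
        return current, f"Departs from upstream {upstream.name} because {reason.strip()}"
    # No explanation given: hold the upstream rating.
    return upstream, f"Held at upstream floor {upstream.name}"
```

Returning the note together with the rating means a downgrade cannot reach the memo without its explanation.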

## Load the playbook

Read `~/.claude/plugins/config/claude-for-legal/privacy-legal/CLAUDE.md` → `## DPA playbook`. Also read `## Privacy policy commitments` — the DPA can't contradict what the privacy policy promises.

## Federal sectoral overlay (ask first, before the term-by-term walk)

Before walking the term-by-term review, answer: **does the data flowing through this DPA include any federally regulated category?** GDPR and state consumer-privacy law supply one floor; federal sectoral law often supplies another that does not appear in the generic DPA playbook. A DPA that is GDPR-complete can still be GLBA-blind, HIPAA-blind, or COPPA-blind, and a fintech / healthtech / edtech / kidtech counterparty will notice.

> **Activity-based federal overlays — ask first:**
>
> Does this processing touch:
> - **Financial account data or "nonpublic personal information" about consumers** (GLBA / Reg P)? If yes, the DPA needs: (a) an NPI-sharing restriction consistent with 15 U.S.C. § 6802(a)-(c) and Reg P (no sharing for marketing to non-affiliated third parties without opt-out / opt-in), (b) safeguards language aligned with the Safeguards Rule (16 C.F.R. Part 314), (c) incident notification that reaches FTC/OCC timing where applicable, (d) a clean carve-out so a CCPA § 1798.145(e) exemption doesn't accidentally waive GLBA-level obligations.
> - **Protected health information held by a covered entity or business associate** (HIPAA Privacy / Security Rules)? If yes, the DPA needs: a Business Associate Agreement (BAA) layered with or integrated into the DPA per 45 C.F.R. § 164.504(e), breach notification timing aligned with HITECH (60 days to CE; CE 60 days to HHS; 500+ threshold for media), permitted-uses clause, subcontractor BAA flow-down. A commercial DPA without BAA flow-down for PHI is a defect.
> - **Education records held by a school or a service provider acting for a school** (FERPA)? If yes, the DPA needs: a "school official" / directory-information framing consistent with 34 C.F.R. § 99.31, parental-consent flow-through, state student-privacy analog handling (NY Ed Law 2-d, CA SOPIPA, IL SOPPA).
> - **Data from children under 13 collected by an operator of an online service directed to children or with actual knowledge** (COPPA)? If yes, the DPA needs: verifiable parental consent (VPC) flow-through, retention limits, deletion-on-request machinery, and a prohibition on behavioral advertising absent VPC.
> - **Another sectoral federal regime** (VPPA for video-viewing records, CPNI rules for carrier data, DPPA for DMV records, TCPA and STIR/SHAKEN for calls/SMS, Reg S-P under GLBA for broker-dealers, FTC Act § 5 for unfair/deceptive practices around sensitive data)?
>
> If yes to any: the federal overlay usually supplies the controlling substantive restriction, not just an exemption from a state consumer privacy law. Research the currently-operative provision and cite it. A DPA that is "exempt" from CCPA under § 1798.145(e) because it is GLBA-covered is still subject to the GLBA restrictions — the CCPA exemption moves the governing framework, it doesn't eliminate it. Flag sectoral gaps in the deal-breakers list alongside GDPR / state-privacy gaps.

If no sectoral overlay applies, say so explicitly ("no federally regulated data categories identified; sectoral overlay n/a") so the reviewing attorney can see the check ran and was not skipped.
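
The overlay check amounts to a lookup from data category to required clauses, followed by a gap report. A minimal sketch, assuming someone has already labeled the data categories and the clauses present in the DPA: the category keys and clause labels are hypothetical shorthand for the items listed above, and a clause being present says nothing about whether it is legally sufficient.

```python
# Hypothetical labels; each set paraphrases the "DPA needs" list for that regime.
OVERLAYS = {
    "npi": ("GLBA / Reg P", {"npi_sharing_restriction", "safeguards_language",
                             "incident_notification", "ccpa_carve_out"}),
    "phi": ("HIPAA", {"baa", "breach_timing", "permitted_uses",
                      "subcontractor_baa_flow_down"}),
    "education_records": ("FERPA", {"school_official_framing", "parental_consent",
                                    "state_analog_handling"}),
    "under_13": ("COPPA", {"vpc_flow_through", "retention_limits",
                           "deletion_on_request", "behavioral_ad_prohibition"}),
}

NOT_APPLICABLE = "no federally regulated data categories identified; sectoral overlay n/a"


def overlay_report(categories: set[str], clauses_present: set[str]) -> list[str]:
    """Return one line per flagged category, or the explicit n/a note."""
    if not categories:
        return [NOT_APPLICABLE]
    lines = []
    for category in sorted(categories):
        if category not in OVERLAYS:
            # Other sectoral regimes (VPPA, DPPA, ...) have no checklist here.
            lines.append(f"{category}: research the operative regime")
            continue
        regime, required = OVERLAYS[category]
        missing = sorted(required - clauses_present)
        lines.append(f"{regime}: missing {', '.join(missing)}" if missing
                     else f"{regime}: all listed clauses present")
    return lines
```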

## The term-by-term review

### Core terms (check every DPA)

Walk every DPA through these terms, clause by clause. The *specific* numeric and substantive positions (notice periods, breach timelines, acceptable/unacceptable floors) come from `~/.claude/plugins/config/claude-for-legal/privacy-legal/CLAUDE.md` → `## DPA playbook`. The regulatory floors that any DPA has to clear come from primary law — **research the currently operative rule** for each applicable regime and cite primary sources before stating a floor.

> **No silent supplement.** If a research query to the configured legal research tool returns few or no results for a regime's breach window, transfer-mechanism requirement, subprocessor-change rule, or any other floor, report what was found and stop. Do NOT fill the gap from web search or model knowledge without asking. Say: "The search returned [N] results from [tool]. Coverage appears thin for [regime / topic]. Options: (1) broaden the search query, (2) try a different research tool, (3) search the web — results will be tagged `[web search — verify]` and should be checked against a primary source before relying, or (4) flag as unverified and stop. Which would you like?" A lawyer decides whether to accept lower-confidence sources.
>
> **Source attribution tiering.** Tag every citation in the review — regulatory floors, SCC versions, adequacy decisions, regulator guidance, case law — with its source. For model-knowledge citations, use one of three tiers rather than a single blanket "verify" tag:
>
> - `[settled]` — stable, well-known statutory and regulatory references unlikely to have changed (e.g., GDPR Art. 28, Art. 33 72-hour breach notice, SCC Decision 2021/914 by number). Still verify before filing, but lower priority.
> - `[verify]` — model-knowledge citations that are real but should be verified: specific implementing regulations, regulator guidance, case holdings, adequacy decisions, SCC modules and versions, UK Addendum / IDTA status, thresholds, effective dates.
> - `[verify-pinpoint]` — pinpoint citations (specific subsection letters, clause numbers within SCCs, paragraph numbers, volume/page references) carry the highest fabrication risk and should ALWAYS be verified against a primary source.
>
> Tool-retrieved citations keep their source tag (`[Westlaw]`, `[Commission / regulator site]`, or the MCP tool name); web-search citations remain `[web search — verify]`; user-supplied citations remain `[user provided]`. The tiering surfaces the real verification work — a reader who verifies everything verifies nothing. Never strip or collapse the tags.

| Term | Looking for | Playbook field | Common fights |
|---|---|---|---|
| **Roles** | Clear controller/processor designation; matches reality | — | Counterparty labels the relationship (e.g., "joint controller") in a way that doesn't match reality |
| **Processing scope** | Limited to documented instructions; defined purposes | — | Open-ended scope expanders ("and related purposes") |
| **Subprocessors** | Current list disclosed, change mechanism defined | Subprocessor changes | Blanket approval vs. veto vs. notice-only |
| **Security measures** | Annex references specific controls or standards | Security standards | "Appropriate technical and organizational measures" with no annex is an empty promise |
| **Breach notification** | Defined trigger ("discovery" vs. "confirmation"), defined timeline | Breach notification | Timeline tightness; clock trigger; "without undue delay" is vague |
| **Audit rights** | Method (report vs. on-site), frequency, notice, cost allocation | Audit rights | On-site audits on tight notice |
| **International transfers** | Transfer mechanism identified, supplementary measures, transfer impact assessment reference | Transfers | Outdated or missing transfer mechanisms |
| **Deletion/return** | Timeline post-termination, certification, backup carveout | Deletion on termination | "Commercially reasonable" deletion sets no measurable deadline or standard |
| **Liability** | Within MSA cap or separate; carveouts | Liability for data | Uncapped data breach liability is an existential risk for the paying party |
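
Every floor cited while walking these terms needs a source tag, and that part is mechanically checkable. A rough lint sketch, assuming each citation is one string ending in its bracketed tag; `untagged` and the `tool_names` parameter are hypothetical. It checks only that a recognized tag is present, not that the citation is accurate or correctly tiered.

```python
import re
from collections.abc import Iterable

# Tags named in the source-attribution rule (\u2014 is the dash in the web-search tag).
FIXED_TAGS = {
    "settled", "verify", "verify-pinpoint",
    "web search \u2014 verify", "user provided",
    "Westlaw", "Commission / regulator site",
}

# Assumed layout: the tag is the last bracketed group in the citation string.
TRAILING_TAG = re.compile(r"\[([^\[\]]+)\]\s*$")


def untagged(citations: Iterable[str], tool_names: Iterable[str] = ()) -> list[str]:
    """Return citations whose trailing tag is missing or unrecognized."""
    allowed = FIXED_TAGS | set(tool_names)  # MCP tool names are valid tags too
    flagged = []
    for citation in citations:
        match = TRAILING_TAG.search(citation)
        if match is None or match.group(1) not in allowed:
            flagged.append(citation)
    return flagged


flagged = untagged(["GDPR Art. 28 [settled]", "SCC Decision 2021/914"])
# flagged == ["SCC Decision 2021/914"]
```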

### When we're the processor: defensive review

Customer DPAs try to push operational burden onto us. For each clause below, compare the customer's ask to the playbook. Where the customer's ask is outside the playbook, push back to the team's standard position (from the config CLAUDE.md) and be ready to fall back to the acceptable position.

| Clause | Risk | Research / playbook lookup |
|---|---|---|
| Subprocessor approval right (veto) | Can't add infrastructure without customer-by-customer approval | Apply playbook position on subprocessor changes |
| On-site audit on short notice | Unworkable at scale | Apply playbook position on audit rights |
| Aggressive breach notification window | Often demands notice before we know what happened | Research the regulatory floor for each applicable regime (cite primary sources); compare to playbook position |
| Hard data residency (single country or data center) | May not match our architecture | Apply playbook position on data location; confirm what we can actually commit to |
| Processor liability uncapped | Bet-the-company | Apply playbook position on liability for data |
| Customer may issue binding "instructions" | Open-ended operational control | Define instructions as "documented in the Agreement or agreed in writing" |
| Deletion on very short timeline | Backup and log retention makes this impossible | Apply playbook position on deletion on termination; document backup rotation carveout |
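
For numeric terms, the standard / acceptable / escalate ladder can be sketched as a pair of thresholds. This example uses the deletion timeline and assumes a longer period favors us as processor. `Position`, `processor_response`, and the 90/60-day figures are hypothetical; real values come from the config CLAUDE.md.

```python
from dataclasses import dataclass


@dataclass(frozen=True)
class Position:
    """Hypothetical playbook entry for a deletion timeline, in days."""
    standard_days: int    # opening position
    acceptable_days: int  # shortest period we can accept without escalating


def processor_response(ask_days: int, position: Position) -> str:
    """Map the customer's requested deletion period to a negotiating response."""
    if ask_days >= position.standard_days:
        return "accept"
    if ask_days >= position.acceptable_days:
        return "push to standard; their ask is an acceptable fallback"
    return "push to standard; escalate if they stay below the acceptable position"


deletion = Position(standard_days=90, acceptable_days=60)  # placeholder values
response = processor_response(10, deletion)
```

The bottom rung routes to escalation instead of returning a yes or no, because accepting terms outside the fallbacks is not this skill's call.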

### When we're the controller: protective review

Vendor DPAs tend to commit to as little as possible. For each clause (or missing clause) below, compare to the controller-side playbook.

| Clause | Gap | Research / playbook lookup |
|---|---|---|
| No subprocessor list | Don't know who touches our data | Require published current list + advance notice per playbook |
| "Industry standard security" | Means nothing | Require annex with specific controls, or reference to a named standard (e.g., SOC 2, ISO 27001) |
| No breach notification timeline | They tell us whenever | Research applicable regulatory floor; require playbook position |
| No audit rights at all | Can't verify anything | Require at minimum an independent audit report per playbook |
| Vendor can use data for "service improvement" | Potential training on our data | Strike; processing limited to providing the service to us |
| No international transfer mechanism | No lawful transfer mechanism | **Research the currently operative transfer mechanism** for the corridor in question (origin/destination jurisdictions, applicable regime, any adequacy decision, any supplementary measures). Cite primary sources and verify currency. |
| No deletion commitment | Data lives forever | Require playbook position on deletion + certification on request |
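
Most rows in this table are about something absent, so a checklist that treats "not found" as a gap fits well. A minimal sketch, assuming the reviewer has already read the vendor DPA and recorded what it contains; the `VendorDpa` fields and the short ask strings are hypothetical paraphrases of the table.

```python
from dataclasses import dataclass


@dataclass
class VendorDpa:
    """Hypothetical findings; every field defaults to not found in the DPA."""
    subprocessor_list: bool = False
    security_annex_or_standard: bool = False
    breach_timeline: bool = False
    audit_rights: bool = False
    service_improvement_use: bool = False
    cross_border: bool = False
    transfer_mechanism: bool = False
    deletion_commitment: bool = False


def controller_asks(dpa: VendorDpa) -> list[str]:
    """Return the asks triggered by gaps, in table order."""
    checks = [
        (not dpa.subprocessor_list, "Require current list + advance notice"),
        (not dpa.security_annex_or_standard, "Require annex or named standard"),
        (not dpa.breach_timeline, "Require playbook breach timeline"),
        (not dpa.audit_rights, "Require independent audit report"),
        # Here the problem is a clause being present, not absent.
        (dpa.service_improvement_use, "Strike service-improvement use"),
        # Only a gap when data actually crosses a border.
        (dpa.cross_border and not dpa.transfer_mechanism, "Research transfer mechanism"),
        (not dpa.deletion_commitment, "Require deletion + certification"),
    ]
    return [ask for is_gap, ask in checks if is_gap]
```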

## Consistency check: privacy policy

The DPA we sign can't provide for processing the privacy policy doesn't cover, and the privacy policy can't promise something the DPA doesn't support.

- If the DPA commits to processing only for purposes X, Y, Z — does the privacy policy list those purposes?
- If the privacy policy says "we never sell data" — does any DPA clause look like a sale under CCPA?
- If the privacy policy names specific subprocessor categories — does the DPA subprocessor list match?

Flag mismatches. They're usually the privacy policy being stale, not the DPA being wrong, but someone needs to fix one of them.
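
The purpose and subprocessor-category checks are two-way list comparisons. A minimal sketch, assuming both documents have been reduced to short labels that use the same vocabulary; `mismatches` and the sample labels are hypothetical. Whether a clause looks like a sale under CCPA is a legal judgment and is not covered by this kind of comparison.

```python
from collections.abc import Iterable


def mismatches(dpa_items: Iterable[str], policy_items: Iterable[str]) -> dict[str, list[str]]:
    """Compare labels in both directions, ignoring case and outer whitespace."""
    dpa = {item.strip().lower() for item in dpa_items}
    policy = {item.strip().lower() for item in policy_items}
    return {
        "dpa_only": sorted(dpa - policy),     # in the DPA, not in the policy
        "policy_only": sorted(policy - dpa),  # in the policy, not in the DPA
    }


# Hypothetical purpose lists.
result = mismatches(["Hosting", "Support", "Analytics"], ["hosting", "support", "billing"])
# result == {"dpa_only": ["analytics"], "policy_only": ["billing"]}
```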

## Redline granularity

**Edit at the smallest possible granularity.** A redline is a negotiation artifact, not a rewrite. Wholesale clause replacement signals "we threw out your drafting" — it's aggressive, it forces the counterparty to re-read the whole clause, and it discards the parts of their drafting that were fine. Surgical redlines — strike a word, insert a phrase, restructure a subclause — signal "we have specific asks" and are faster to read, understand, and accept.

Default to the smallest edit that achieves the playbook position:
- Replace a **word** before a phrase. ("twelve (12)" → "twenty-four (24)")
- Replace a **phrase** before a sentence. ("paid by the Buyer" → "paid and payable by the Buyer")
- Restructure a **subclause** before replacing the sentence. (Add "(a)" and "(b)" to split a compound condition.)
- Replace a **sentence** before replacing the clause.
- Only replace a **whole clause** when the counterparty's version is so far from your position that surgical edits would be harder to read than a fresh draft — and when you do, say so in the transmittal: "We've replaced §8.2 rather than marking it up because the changes were extensive. Happy to walk you through the delta."

When in doubt, smaller. A client who receives a surgical redline trusts that you read carefully. A client who receives a wholesale replacement wonders whether you read at all.
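
A word-level diff is one way to preview how small a proposed edit really is. This sketch uses Python's `difflib.SequenceMatcher` over words; the `redline` helper and the markup (`~~` for struck text, `**` for inserted text) are assumptions for illustration, not a house format or a substitute for tracked changes.

```python
import difflib


def redline(theirs: str, ours: str) -> str:
    """Hypothetical helper: mark only the words that differ between two drafts."""
    old, new = theirs.split(), ours.split()
    matcher = difflib.SequenceMatcher(None, old, new, autojunk=False)
    parts = []
    for op, i1, i2, j1, j2 in matcher.get_opcodes():
        if op == "equal":
            parts.extend(old[i1:i2])  # counterparty drafting we keep
            continue
        if i2 > i1:
            parts.append("~~" + " ".join(old[i1:i2]) + "~~")  # struck
        if j2 > j1:
            parts.append("**" + " ".join(new[j1:j2]) + "**")  # inserted
    return " ".join(parts)


print(redline("paid by the Buyer", "paid and payable by the Buyer"))
# paid **and payable** by the Buyer
```

If the preview comes out mostly struck and inserted text, the edit is drifting toward a whole-clause replacement, which needs a note in the transmittal.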

## Output

Prepend the work-product header from `~/.claude/plugins/config/claude-for-legal/privacy-legal/CLAUDE.md` `## Outputs` (it differs by user role — see `## Who's using this`).

```markdown
[WORK-PRODUCT HEADER — per plugin config ## Outputs]

# DPA Review: [Counterparty]

**Direction:** [We are processor / We are controller]
**Reviewed:** [date]
**Attached to:** [MSA / standalone]

---

## Bottom line

[Two sentences. Can we sign? What has to change?]

**Issues:** [N]🟢 [N]🟡 [N]🟠 [N]🔴

---

## Term-by-term

[For each core term, use a standard deviation-memo format: what the
counterparty's DPA says, what our playbook says, the gap, the risk, and the
proposed redline language. Keep each term to a short self-contained block so a
reviewer can skim.]

---

## Privacy policy consistency

[🟢 Consistent | 🟡 Flags: list]

---

## Recommended redlines

[Consolidated — ready to send back]

---

## If they won't move

[For each issue: the fallback from the config CLAUDE.md, or escalation routing if no
fallback exists]
```
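
The `**Issues:**` counts should match the term-by-term ratings, so it is safer to derive them than to count by hand. A small sketch, assuming one rating per term; `issues_line` and the sample ratings are hypothetical.

```python
from collections import Counter

# Order used by the template's Issues line.
RATINGS = ("🟢", "🟡", "🟠", "🔴")


def issues_line(ratings_by_term: dict[str, str]) -> str:
    """Hypothetical helper: build the Issues line from per-term ratings."""
    counts = Counter(ratings_by_term.values())
    unknown = set(counts) - set(RATINGS)
    if unknown:
        raise ValueError(f"Unrecognized rating(s): {sorted(unknown)}")
    # Counter returns 0 for missing keys, so empty tiers still appear.
    return "**Issues:** " + " ".join(f"{counts[r]}{r}" for r in RATINGS)


line = issues_line({"Roles": "🟢", "Audit rights": "🟠", "Liability": "🔴", "Subprocessors": "🟢"})
# line == "**Issues:** 2🟢 0🟡 1🟠 1🔴"
```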

## International transfers note

If the DPA contemplates cross-border data transfers, **research the currently operative transfer mechanism requirements** for the applicable corridor(s). For each origin/destination pair, identify: the applicable regime, whether any adequacy decision is in force, which transfer mechanism is required or available (e.g., Standard Contractual Clauses and their applicable version/module, UK Addendum or IDTA, BCRs, derogations), whether a transfer impact assessment or equivalent is required, and what supplementary measures may be needed. Cite primary sources (regulation, Commission decision, regulator guidance, controlling case law) with pinpoint cites and verify currency — adequacy decisions, SCC versions, and required supplementary measures change through new Commission decisions, court rulings, and regulator guidance. Flag uncertainty for attorney verification.

If there is an international transfer and no transfer mechanism covers it, rate it 🔴: the DPA gives the transfer no lawful footing.
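
One way to keep the per-corridor findings honest is to record "not yet verified" separately from "no". This sketch assumes a verified, in-force adequacy decision covers a transfer on its own, which the attorney should confirm per regime. The `Corridor` fields and flag strings are hypothetical, and the inputs come from the research, not from the code.

```python
from dataclasses import dataclass
from typing import Optional


@dataclass
class Corridor:
    """Hypothetical record of research results for one origin/destination pair."""
    origin: str
    destination: str
    adequacy_in_force: Optional[bool] = None  # None means not yet verified
    mechanism: Optional[str] = None           # e.g. SCCs with version and module
    tia_required: bool = False
    tia_referenced: bool = False


def corridor_flags(c: Corridor) -> list[str]:
    """Return the flags to carry into the memo for this corridor."""
    flags = []
    if c.adequacy_in_force is None:
        flags.append("verify adequacy status")
    # Assumption: only verified adequacy or a named mechanism covers the transfer.
    if c.adequacy_in_force is not True and not c.mechanism:
        flags.append("RED: no transfer mechanism")
    if c.tia_required and not c.tia_referenced:
        flags.append("TIA needed")  # flagged only; this skill does not perform it
    return flags
```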

## Gate: signing a DPA

Reviewing a DPA is research. *Signing* it — or instructing someone to countersign on our behalf — is the consequential act.

**Before proceeding to sign or countersign a DPA (including returning an executed version, consenting to automatic execution on a counterparty platform, or instructing a signatory to execute):** Read `## Who's using this` in `~/.claude/plugins/config/claude-for-legal/privacy-legal/CLAUDE.md`. If the Role is Non-lawyer, say:

> Signing a DPA is a legal act — it binds the company to specific data-protection obligations that flow to regulators and data subjects. Have you reviewed this with an attorney? If yes, proceed. If no, here's a brief to bring to them:
>
> [Generate a 1-page summary: counterparty, direction (we are processor / controller), the terms that deviate from the playbook and how they were resolved, any open fallback decisions, and the three things to ask the attorney before executing.]
>
> If you need to find a licensed attorney, solicitor, barrister, or other authorised legal professional in your jurisdiction: your professional regulator's referral service is the fastest starting point (state bar in the US, SRA/Bar Standards Board in England & Wales, Law Society in Scotland/NI/Ireland/Canada/Australia, or your jurisdiction's equivalent).

Do not proceed past this gate without an explicit yes.
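
The gate is meant to fail closed: silence or a hedged answer is not a yes. A minimal sketch of the gate for the Non-lawyer role; `signing_gate` and its return strings are hypothetical.

```python
from typing import Optional


def signing_gate(role: str, answer: Optional[str]) -> str:
    """Hypothetical helper: decide the next step before a DPA is signed."""
    # The gate applies when the Role is Non-lawyer.
    if not role.startswith("Non-lawyer"):
        return "proceed"
    if answer is None:
        return "ask whether an attorney has reviewed"
    # Only an explicit yes opens the gate.
    if answer.strip().rstrip(".!").lower() == "yes":
        return "proceed"
    return "hold and generate the attorney brief"
```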

## Close with the next-steps decision tree

End with the next-steps decision tree per CLAUDE.md `## Outputs`. Customize the options to what this skill just produced — the five default branches (draft the X, escalate, get more facts, watch and wait, something else) are a starting point, not a lock-in. The tree is the output; the lawyer picks.

## What this skill does not do

- It doesn't draft a DPA from scratch. If the answer is "use our template," pull the template from the seed docs path in the config CLAUDE.md.
- It doesn't do the Transfer Impact Assessment itself — it flags when one is needed.
- It doesn't decide whether to accept terms outside the fallbacks. It routes those per the escalation table.
