---
name: dsar-response
description: >
  Walk through a Data Subject Access Request (or deletion, portability, correction
  request) and draft the response — verify identity, locate data system-by-system,
  assess exemptions, draft the acknowledgment and substantive response letters.
  Use when a DSAR comes in, the user pastes an access/deletion/portability/correction
  request, or says "DSAR came in", "access request", "right to be forgotten", or
  "someone wants their data".
argument-hint: "[paste the request, or describe it]"
---

# /dsar-response

1. Load `~/.claude/plugins/config/claude-for-legal/privacy-legal/CLAUDE.md` → DSAR process (systems list, verification method, SLA).
2. Run the workflow below.
3. Classify request type. Check escalation triggers — if any fire, route before proceeding.
4. Walk through: verify identity → walk systems list → exemption analysis → draft.
5. Output drafts of both letters (acknowledgment and substantive response). Do NOT send; a human reviews and sends.
6. Log the DSAR per house process.

**Before pasting the request:** the request will contain the data subject's PII. Confirm your session and output storage meet your data-handling requirements. Redact anything you don't need (ID attachments, unrelated email threads). Do not store the subject's name in filenames.

```
/privacy-legal:dsar-response
[paste the request email]
```

---

# DSAR Response Drafting

## Matter context

**Matter context.** Check `## Matter workspaces` in the practice-level CLAUDE.md. If `Enabled` is `✗` (the default for in-house users), skip the rest of this paragraph — skills use practice-level context and the matter machinery is invisible. If enabled and there is no active matter, ask: "Which matter is this for? Run `/privacy-legal:matter-workspace switch <slug>` or say `practice-level`." Load the active matter's `matter.md` for matter-specific context and overrides. Write outputs to the matter folder at `~/.claude/plugins/config/claude-for-legal/privacy-legal/matters/<matter-slug>/`. Never read another matter's files unless `Cross-matter context` is `on`.
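
The routing rule can be sketched as two small checks. This is a minimal illustration, assuming the `Enabled` and `Cross-matter context` settings have already been read into booleans; the helper names `matter_folder` and `may_read` are hypothetical.

```python
import os
from pathlib import Path
from typing import Optional

MATTERS = Path(os.path.expanduser(
    "~/.claude/plugins/config/claude-for-legal/privacy-legal/matters"
))


def matter_folder(enabled: bool, active_slug: Optional[str]) -> Optional[Path]:
    """Hypothetical helper: the matter folder, or None for practice-level context."""
    if not enabled or active_slug == "practice-level":
        return None
    if active_slug is None:
        # Workspaces are on but no matter is active: stop and ask the user.
        raise LookupError("Which matter is this for?")
    return MATTERS / active_slug


def may_read(slug: str, active_slug: Optional[str], cross_matter_on: bool) -> bool:
    """Hypothetical helper: other matters are readable only with cross-matter on."""
    return slug == active_slug or cross_matter_on
```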

---

## Purpose

A DSAR has a deadline (set by the applicable regime), a process (verify, locate, assess exemptions, respond), and a way to go wrong at each step: data sent to the wrong person, a missed system, an unsupported exemption, a late letter. This skill walks through each step and drafts the response.

## Jurisdiction assumption

This analysis assumes the jurisdictional scope specified in your configuration. Privacy rules, response deadlines, and lawful bases vary materially by jurisdiction (GDPR vs. state consumer privacy laws vs. sectoral). If the data subject, processing activity, or controller is in a different jurisdiction than configured, this analysis may not apply as written.

## Load the process

Read `~/.claude/plugins/config/claude-for-legal/privacy-legal/CLAUDE.md` → `## DSAR process`. That section has:
- The systems list (every place user data lives)
- Identity verification method
- Response SLA
- Who handles routine vs. who gets escalated

If the systems list is empty or stale, flag it. A DSAR response cannot be complete if you don't know where to look.

## Workflow

### Step 1: Classify the request

Identify which right the data subject is invoking. Common categories:

- **Access** — copy of their data + information about processing
- **Deletion / erasure** — remove their data (subject to exemptions)
- **Portability** — their data in machine-readable format
- **Correction / rectification** — fix inaccurate data
- **Objection** — stop a particular processing (often marketing)
- **Restriction** — pause processing pending a dispute
- **Opt-out of sale/share / automated decision-making** — regime-specific rights

**Research the applicable rule before proceeding.** For each invoked right, identify the jurisdiction(s) whose law applies (GDPR, UK GDPR, CCPA/CPRA, other US state privacy laws, sectoral regimes). Cite the controlling statute or regulation with pinpoint references — the specific article/section, the scope of the right, any carve-outs. Note effective dates; data subject rights are amended frequently (new state laws each legislative session). Flag uncertainty and escalate for attorney verification rather than stating a rule you haven't confirmed.

> **No silent supplement.** If a research query to the configured legal research tool returns few or no results for the jurisdiction's rights, exemptions, or deadlines, report what was found and stop. Do NOT fill the gap from web search or model knowledge without asking. Say: "The search returned [N] results from [tool]. Coverage appears thin for [regime / right]. Options: (1) broaden the search query, (2) try a different research tool, (3) search the web — results will be tagged `[web search — verify]` and should be checked against a primary source before relying, or (4) flag as unverified and stop. Which would you like?" A lawyer decides whether to accept lower-confidence sources.
>
> **Source attribution tiering.** Tag every citation with its source. For model-knowledge citations, use one of three tiers rather than a single blanket "verify" tag:
>
> - `[settled]` — stable, well-known statutory and regulatory references unlikely to have changed (e.g., GDPR Art. 33, CCPA § 1798.100, FTC Act § 5, 45-day CCPA response window under § 1798.130(a)(2) as a concept). Still verify before filing, but lower priority.
> - `[verify]` — model-knowledge citations that are real but should be verified: specific implementing regulations, agency guidance, case holdings, thresholds, effective dates, post-2023 amendments.
> - `[verify-pinpoint]` — pinpoint citations (specific subsection letters, volume/page numbers, paragraph numbers, regulatory subpart references) carry the highest fabrication risk and should ALWAYS be verified against a primary source.
>
> Tool-retrieved citations keep their source tag (`[Westlaw]`, `[issuing authority site]`, or the MCP tool name); web-search citations remain `[web search — verify]`; user-supplied citations remain `[user provided]`. The tiering surfaces the real verification work — a reader who verifies everything verifies nothing. Never strip or collapse the tags.
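
One way to see what the tiers buy the reviewer is to turn them into a work queue. A minimal sketch for model-knowledge citations, where each citation is a string ending in its bracketed tag; `verification_queue` is a hypothetical name.

```python
import re

# Lower rank = verify sooner. Covers the three model-knowledge tiers only.
RANK = {
    "verify-pinpoint": 0,
    "verify": 1,
    "settled": 2,
}
TRAILING_TAG = re.compile(r"\[([^\[\]]+)\]\s*$")


def verification_queue(citations: list) -> list:
    """Hypothetical helper: order citations by risk, leaving every tag in place."""
    ranked = []
    for cite in citations:
        match = TRAILING_TAG.search(cite)
        if match is None:
            raise ValueError(f"untagged citation: {cite}")
        if match.group(1) not in RANK:
            raise ValueError(f"not a model-knowledge tier: {cite}")
        ranked.append((RANK[match.group(1)], cite))
    # sorted() is stable, so citations of equal rank keep their original order.
    return [cite for _, cite in sorted(ranked, key=lambda pair: pair[0])]


queue = verification_queue([
    "GDPR Art. 33 [settled]",
    "CCPA § 1798.130(a)(2) [verify-pinpoint]",
])
```

An untagged citation raises instead of receiving a default rank, so a stripped tag is caught rather than hidden.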

Some requests are combinations — "delete my account and send me my data first" is deletion + portability. Handle as two linked requests.
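
A combined request might be split into linked records like this. The sketch assumes rights that hand data over should run before deletion, since deleted data can no longer be produced; `split_request` and the reference format are hypothetical.

```python
# Assumed ordering: disclose first, delete last, everything else in between.
ORDER = {"access": 0, "portability": 0, "deletion": 2}


def split_request(ref: str, rights: list) -> list:
    """Hypothetical helper: one record per right, all linked to the same reference."""
    ordered = sorted(rights, key=lambda right: ORDER.get(right, 1))
    return [
        {"id": f"{ref}-{n}", "linked_to": ref, "right": right}
        for n, right in enumerate(ordered, start=1)
    ]


linked = split_request("DSAR-0001", ["deletion", "portability"])
```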

### Step 2: Verify identity

Per the method in `~/.claude/plugins/config/claude-for-legal/privacy-legal/CLAUDE.md`. Common approaches:

- **Logged-in verification:** Request came from within an authenticated session → identity confirmed
- **Email match:** Request came from an email on file → usually sufficient for low-risk requests
- **Additional verification:** For high-value accounts or deletion requests → challenge question, phone verification, ID document

**Calibrate to risk.** Over-verifying turns the DSAR process into a barrier, which invites regulator scrutiny. Under-verifying risks handing the data subject's data to an impersonator.
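
The three approaches overlap (a deletion request can arrive from a logged-in session), so it helps to see one possible precedence written out. This sketch assumes the higher-risk rule wins; that ordering and the name `verification_level` are assumptions, and the configured method controls.

```python
def verification_level(*, right: str, logged_in: bool,
                       email_on_file: bool, high_value: bool) -> str:
    """Hypothetical helper: pick the lightest check that fits the risk."""
    # Assumption: deletion and high-value accounts outrank a logged-in session.
    if high_value or right == "deletion":
        return "additional verification"
    if logged_in:
        return "confirmed by session"
    if email_on_file:
        return "email match"
    # Nothing ties the requester to the account yet.
    return "additional verification"
```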

If identity can't be verified:

```markdown
We were unable to verify that this request came from the individual whose data
is at issue. To proceed, please [verification step]. We cannot provide personal
data in response to a request we cannot verify.
```

This pauses the clock (arguably) but don't sit on it — respond to say you need verification within a few days, not on day 29.

### Step 3: Locate the data

Walk the systems list from `~/.claude/plugins/config/claude-for-legal/privacy-legal/CLAUDE.md`. For each system:

| System | Queried? | Data found? | What was found / notes |
|---|---|---|---|
| Production database | | | |
| Analytics (e.g., Mixpanel, Amplitude) | | | |
| Support tickets (e.g., Zendesk) | | | |
| CRM (e.g., Salesforce, HubSpot) | | | |
| Email marketing (e.g., Marketo) | | | |
| Logs | | | |
| Backups | | | (note: usually exempt from deletion — see below) |
| Third-party processors | | | (they may need to be notified for deletion) |

For a B2B processor: the "data subject" is usually *your customer's* end user. Check whether this is actually your customer's DSAR to handle, not yours. Many processor DPAs say "forward DSARs to the controller."
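
The systems table is complete only when every configured system has been queried and has an answer, including "nothing found". A minimal sketch of that check, assuming the systems list is already loaded as strings; `SystemCheck` and `open_systems` are hypothetical names, and a human or connected tool still runs the queries.

```python
from dataclasses import dataclass
from typing import Optional


@dataclass
class SystemCheck:
    """Hypothetical record mirroring one row of the systems table."""
    system: str
    queried: bool = False
    found: Optional[bool] = None  # None = no answer yet; False = queried, nothing held
    notes: str = ""


def open_systems(configured: list, checks: list) -> list:
    """Return configured systems that still lack a recorded answer."""
    if not configured:
        raise ValueError("systems list is empty: flag it before going further")
    answered = {c.system for c in checks if c.queried and c.found is not None}
    return [system for system in configured if system not in answered]


remaining = open_systems(
    ["Production database", "Logs", "Backups"],
    [SystemCheck("Production database", True, True), SystemCheck("Logs", True, False)],
)
```

Driving the check from the configured list, not from the rows filled in, is what exposes a system nobody looked at.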

### Step 4: Exemption analysis

Not everything gets produced or deleted. **Research the applicable rule before proceeding.** For each item, identify every exemption that plausibly applies under the regime in scope (e.g., third-party privacy, privilege, trade secret, security, legal obligation to retain, establishment/defense of legal claims, transactional necessity, backup rotation accommodations, freedom of expression). Cite the controlling statute, regulation, or case with a pinpoint cite. Exemption scope varies by jurisdiction and regime — verify currency and flag uncertainty.

**Don't narrow the list on a subjective call.** The skill proposes exemptions where a good-faith basis exists and flags the uncertain ones; the attorney narrows the list before the response goes out. Dropping an exemption that later turns out to apply is costly — once material is disclosed, the exemption is functionally gone. Over-asserting a plausible exemption is correctable by the attorney in review. Prefer the recoverable error.

Every proposed exemption carries an explicit note: **"proposed — requires attorney review before asserting. Regulators scrutinize blanket exemption claims, so the attorney narrows this list; the skill does not."**

Common recurring questions to work through:

- Does the record contain data about *other* people that needs to be redacted before production?
- Is there a specific legal retention obligation that blocks deletion? Cite it.
- Is there an active litigation hold covering this individual's data?
- Are there backup rotation or technical-feasibility accommodations that need to be documented (not used as a general excuse)?

**Document every exemption claimed.** If a regulator asks why you didn't delete something, "we had a legal obligation" needs a citation.
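
These rules can be sketched as a record that always carries the review note and never disappears for lack of a cite. The class name, its fields, and the `CITATION NEEDED` marker are hypothetical; only the note text comes from this step.

```python
from dataclasses import dataclass

REVIEW_NOTE = (
    "proposed \u2014 requires attorney review before asserting. Regulators scrutinize "
    "blanket exemption claims, so the attorney narrows this list; the skill does not."
)


@dataclass(frozen=True)
class ProposedExemption:
    """Hypothetical record for one exemption in the internal analysis."""
    item: str
    exemption: str
    citation: str = ""
    uncertain: bool = False

    def render(self) -> str:
        # Assumed marker: a missing cite is surfaced, not used to drop the entry.
        cite = self.citation.strip() or "CITATION NEEDED"
        flag = " (uncertain)" if self.uncertain else ""
        return f"{self.item}: {self.exemption}{flag}; {cite}; {REVIEW_NOTE}"


line = ProposedExemption("Transaction records", "legal obligation to retain").render()
```

Marking the gap instead of rejecting the record keeps the error recoverable: the attorney can add the cite or strike the entry.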

### Step 5: Draft the response — TWO LETTERS

> **Research-connector pre-flight.** Before emitting either letter or the internal exemption analysis, check whether a legal research connector is reachable for this session — Westlaw, an EUR-Lex / regulator-site connector, or any firm-configured research MCP. Collect this into the reviewer note per CLAUDE.md `## Outputs` — the reviewer note sits on the INTERNAL exemption-analysis and cover memo, NOT on the outward-facing DSAR letters to the data subject. If no connector returns results in Step 1 (right classification), Step 4 (exemption analysis), or the Deadline management research step (or none is configured at run time), record it in the **Sources:** line of the internal reviewer note — e.g., `not connected — cites from training knowledge; claimed exemptions, response deadlines, and extension mechanisms are especially fabrication-prone, verify before asserting any exemption to a data subject or regulator`. Per-citation `[model knowledge — verify]` tags remain inline. Do not emit a standalone banner above the output.

Most regimes expect (or require) a prompt acknowledgment separate from the substantive response. Produce both; do not collapse them into one letter that waits until the 45-day deadline to go out.

- **Step 5a: Acknowledgment letter.** Sent within days of receipt (target: same-day to 3–5 days, always well inside the regime's statutory window). Confirms receipt, states what the controller understands the request to be, states the response clock and the target date, and asks for any identity-verification material still outstanding. Does NOT contain the substantive disclosure. A prompt acknowledgment is the first regulator-visible signal that the DSAR process is working; it also reduces the risk of a duplicate request or an early complaint.
- **Step 5b: Substantive response letter.** The actual disclosure, deletion confirmation, or portability export. Goes out by the statutory deadline (or the internal SLA if tighter), and only after identity verification (Step 2), data location (Step 3), and exemption analysis (Step 4) are complete.

**Before proceeding to send either letter to the data subject:** Read `## Who's using this` in `~/.claude/plugins/config/claude-for-legal/privacy-legal/CLAUDE.md`. If the Role is Non-lawyer:

> Sending a DSAR response has legal consequences — the content, the exemptions claimed, and the omissions are all reviewable by a regulator, and misstatements become enforcement exposure. Have you reviewed this with an attorney? If yes, proceed. If no, here's a brief to bring to them:
>
> [Generate a 1-page summary: data subject, right invoked, applicable regime(s), what was located across the systems list, what is being withheld and under which exemption, identity verification posture, response deadline, and the three things to ask the attorney before the letter goes out.]
>
> If you need to find a licensed attorney, solicitor, barrister, or other authorised legal professional in your jurisdiction: your professional regulator's referral service is the fastest starting point (state bar in the US, SRA/Bar Standards Board in England & Wales, Law Society in Scotland/NI/Ireland/Canada/Australia, or your jurisdiction's equivalent).

Do not proceed past this gate without an explicit yes.

> **Note:** Both DSAR letters are external-facing deliverables sent to the data subject. Do **not** include the work-product header from `~/.claude/plugins/config/claude-for-legal/privacy-legal/CLAUDE.md` `## Outputs` on either letter. Internal notes, logs, and exemption analyses that accompany the letters are attorney work product: keep them separate and prepend the work-product header per that same `## Outputs` section (the header differs by user role; see `## Who's using this`).

> **Before sending either letter:** This is a draft for attorney review, not a response to send. Sending commits the controller to a position, may waive exemptions, and may start a regulator's clock. A licensed attorney reviews, edits, and approves before either letter goes to the data subject. Do not send unreviewed.
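
The conditions in this step can be gathered into one list of blockers for the human sender. A minimal sketch, assuming the work-product header text has been read from the config and passed in; `send_blockers` and its parameters are hypothetical, and nothing here sends anything.

```python
def send_blockers(letter: str, text: str, *, header: str, attorney_approved: bool,
                  identity_verified: bool, analysis_done: bool) -> list:
    """Hypothetical helper: reasons a draft ('5a' or '5b') is not ready to go out."""
    blockers = []
    if not attorney_approved:
        blockers.append("no attorney approval")
    if header and header in text:
        blockers.append("work-product header on an outward-facing letter")
    if letter == "5b":
        # Only the substantive letter waits on Steps 2, 3, and 4.
        if not identity_verified:
            blockers.append("identity not verified")
        if not analysis_done:
            blockers.append("data location or exemption analysis incomplete")
    return blockers
```

The acknowledgment is deliberately not blocked on verification, because it is the letter that asks for it.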

#### Step 5a — Acknowledgment letter template

```markdown
Subject: We received your privacy request — [Company] — [date]

Dear [Name],

We received your [access / deletion / portability / correction] request on [date received].

**Your request, as we understand it:** [one-sentence restatement — e.g., "a copy of all personal data we hold associated with your account, along with the categories of third parties with whom we share it, and deletion of your account after we provide the copy."]

**What happens next:**
- Our target date for the substantive response is [date — no later than the regime's statutory deadline; use internal SLA if tighter]. [If identity verification is outstanding: "We need [specific verification step] before we can proceed — see below."]
- If we need more time because the request is complex or we receive other requests from you at the same time, we will tell you before the initial deadline and explain why. [If the regime allows an extension, cite the controlling provision.]
- No fee applies to this request. [Or: the fee applies only if the regime permits it and the request is manifestly unfounded or excessive — cite the provision.]

[If identity verification is outstanding:]
**To verify your identity,** please [specific verification step — e.g., reply to this email from the address on file with the last 4 digits of the payment method we have on file]. This does not pause our deadline; we continue to work in parallel.

If you have questions, contact [privacy contact].

[Sender]
```

**Clock-start rule.** The response clock starts on receipt of the request, not on completion of identity verification — unless the applicable regime says otherwise. Do not tacitly toll the clock on verification. If a regime has a different trigger, cite it; do not assume.
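
The date arithmetic differs depending on whether the regime counts days (the 45-day CCPA window) or calendar months (the one-month period in GDPR Art. 12(3)). A minimal sketch, assuming a receipt trigger and assuming a month-end overflow falls back to the last day of the target month; weekend and holiday rules are not modeled and must be researched per regime. Both function names are hypothetical.

```python
import calendar
from datetime import date, timedelta


def add_months(start: date, months: int) -> date:
    """Add calendar months. Assumption: overflow clamps to the month's last day."""
    year, month_index = divmod(start.year * 12 + start.month - 1 + months, 12)
    last_day = calendar.monthrange(year, month_index + 1)[1]
    return date(year, month_index + 1, min(start.day, last_day))


def response_deadline(received: date, *, days: int = 0, months: int = 0) -> date:
    """Hypothetical helper. It takes no verification date, so it cannot toll on one."""
    return add_months(received, months) + timedelta(days=days)


received = date(2025, 1, 31)
by_month = response_deadline(received, months=1)  # 2025-02-28
by_days = response_deadline(received, days=45)    # 2025-03-17
```

The same receipt date yields deadlines 17 days apart, which is why the period is cited per regime rather than assumed.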

#### Step 5b — Substantive response letter templates

**Access request response:**

```markdown
Subject: Your Data Access Request — [Company] — [date]

We received your request on [date] for a copy of the personal data we hold about you.

**What we found:**

We hold the following categories of personal data associated with [identifier]:

| Category | Source | Purpose | Retained until |
|---|---|---|---|
| [Account info: name, email] | You, at signup | Account management | Account deletion |
| [Usage data] | Our service | Analytics, product improvement | [period] |
| [Support correspondence] | You | Customer support | [period] |

**Your data is attached** in [format]. [Secure delivery note — password-protected
archive, secure link with expiry, etc.]

**Third parties:** We share data with the following processors: [list or link to
subprocessor page].

**Your other rights:** You may also request [deletion / correction / portability].
To do so, [method].

**Data we did not include:**
- [Category] — [exemption and reason, e.g., "internal security logs — disclosure
  would compromise security measures"]
- [Data about other individuals has been redacted from support correspondence]

If you have questions about this response, contact [privacy contact].
```

**Deletion request response:**

```markdown
Subject: Your Deletion Request — [Company] — [date]

We received your request on [date] to delete the personal data we hold about you.

**What we deleted:**

| Category | System | Deleted on |
|---|---|---|
| [Account and profile] | Production | [date] |
| [Analytics events] | [Amplitude/etc.] | [date] |
| [etc.] | | |

**What we retained and why:**

| Category | Reason | Retained until |
|---|---|---|
| [Transaction records] | Legal obligation (tax record retention, [cite law]) | [date] |
| [Backup snapshots] | Will be deleted on next rotation | [date] |

**Third-party processors:** We have instructed [list] to delete your data from
their systems.

Your account is now closed. If you have questions, contact [privacy contact].
```

### Step 6: Log it

DSARs get audited. Record:
- Date received
- Date identity verified
- Date responded
- What was produced/deleted
- Exemptions claimed and basis
- Who handled it

If your team uses a DSAR tracking tool, create the record there. If not, a log file works.
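
For the log-file option, one JSON object per line is enough. A minimal sketch with separate dates for the two letters; the field names, the JSON Lines format, and the opaque `ref` identifier are assumptions, chosen so the subject's name stays out of the filename.

```python
import json
from dataclasses import asdict, dataclass, field
from pathlib import Path
from typing import Optional


@dataclass
class DsarLogEntry:
    """Hypothetical schema; dates are ISO 8601 strings."""
    ref: str  # opaque identifier, not the data subject's name
    received: str
    handled_by: str
    verified: Optional[str] = None
    acknowledged: Optional[str] = None
    responded: Optional[str] = None
    produced_or_deleted: list = field(default_factory=list)
    exemptions: list = field(default_factory=list)  # each: exemption plus its basis


def append_entry(log_path: Path, entry: DsarLogEntry) -> None:
    """Append one line per update so earlier states stay visible to an auditor."""
    with log_path.open("a", encoding="utf-8") as handle:
        handle.write(json.dumps(asdict(entry)) + "\n")
```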

## Escalation triggers

Per `~/.claude/plugins/config/claude-for-legal/privacy-legal/CLAUDE.md` → Escalation table, escalate when:

- Requester is (or might be) a plaintiff, opposing counsel, or journalist
- Request scope is unusual ("all data including internal communications about me")
- There's a litigation hold on this individual's data (deletion request + lit hold = conflict, lawyer decides)
- Requester is disputing a previous DSAR response
- Any regulator is cc'd or mentioned
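
The triggers above can be sketched as a screen run before Step 2. The keys and the name `escalation_reasons` are hypothetical, and treating an unanswered question as a trigger is an assumption that extends the "or might be" wording of the first item to all five.

```python
# Hypothetical keys, one per trigger in the list.
TRIGGERS = {
    "adverse_requester": "plaintiff, opposing counsel, or journalist",
    "unusual_scope": "unusual request scope",
    "litigation_hold": "litigation hold on this individual's data",
    "disputes_prior_response": "disputing a previous DSAR response",
    "regulator_involved": "regulator cc'd or mentioned",
}


def escalation_reasons(facts: dict) -> list:
    """Return every trigger not ruled out. Assumption: unknown counts as fired."""
    return [label for key, label in TRIGGERS.items() if facts.get(key) is not False]


cleared = {key: False for key in TRIGGERS}
reasons = escalation_reasons({**cleared, "litigation_hold": None})
```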

## Deadline management

**Two-letter rule.** Every DSAR produces an acknowledgment letter (prompt — target same-day to 3–5 days after receipt) AND a substantive response letter (by the statutory deadline). Most regimes either require or expect a prompt acknowledgment separate from the substantive response; a single combined letter sent on day 45 is a process failure even if it is substantively correct.

**Research the currently operative response deadline for the specific right invoked and the applicable jurisdictions.** Check whether an extension mechanism exists, how much extra time it buys, and what notice the data subject must receive to invoke it. Identify when the clock starts (receipt vs. verification vs. some other trigger — default rule is receipt; verify per regime). Cite the controlling statute or regulation with pinpoint references. Note effective dates — data protection response timelines are amended frequently and new state laws introduce their own clocks.

If `~/.claude/plugins/config/claude-for-legal/privacy-legal/CLAUDE.md` → `## DSAR process` records an internal SLA that is tighter than the legal deadline, use the internal SLA and note the legal backstop.

If you're going to need an extension, send the "we need more time" notice well before the first deadline. Day-of extensions look bad.
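
Once the legal deadline is researched and cited, the working dates follow from it. A minimal sketch; `plan_dates` is a hypothetical name, and the 7-day lead for the extension notice is an arbitrary placeholder for "well before", not a legal figure.

```python
from datetime import date, timedelta
from typing import Optional


def plan_dates(legal_deadline: date, sla_date: Optional[date] = None,
               notice_lead_days: int = 7) -> dict:  # 7 is an assumed placeholder
    """Hypothetical helper: working target, legal backstop, extension-notice date."""
    # An internal SLA can only tighten the target, never extend it.
    target = min(legal_deadline, sla_date) if sla_date else legal_deadline
    return {
        "target": target,
        "legal_backstop": legal_deadline,
        "extension_notice_by": legal_deadline - timedelta(days=notice_lead_days),
    }


plan = plan_dates(date(2025, 3, 17), sla_date=date(2025, 3, 3))
```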

## What this skill does not do

- It doesn't query systems directly. It walks you through the checklist; a human (or a connected tool) does the actual queries.
- It doesn't make exemption calls on close cases. It flags them for a lawyer.
- It doesn't send the response. Draft, review, human sends.
