---
name: matter-workspace
description: >
  Manage matter workspaces — create, list, switch, close, or detach (practice-level).
  Keeps one client or engagement's context separate from every other for multi-client
  practitioners. Use when the user wants to open a new matter, switch matters, list
  matters, close/archive a matter, or work at practice-level only.
argument-hint: "<new | list | switch | close | none> [slug]"
---

# /matter-workspace

Practitioners work across multiple clients and matters. A matter workspace keeps one client or engagement's context separate from every other. This skill manages those workspaces.

## Subcommands

- `/privacy-legal:matter-workspace new <slug>` — create a new matter workspace, run a short intake, write `matter.md`
- `/privacy-legal:matter-workspace list` — list matters with status and active flag
- `/privacy-legal:matter-workspace switch <slug>` — set the active matter
- `/privacy-legal:matter-workspace close <slug>` — archive a matter (move to `~/.claude/plugins/config/claude-for-legal/privacy-legal/matters/_archived/`, never delete)
- `/privacy-legal:matter-workspace none` — detach from any active matter, work at practice-level only

## Instructions

1. Read `~/.claude/plugins/config/claude-for-legal/privacy-legal/CLAUDE.md` — confirm the `## Matter workspaces` section is populated. If `Enabled` is `✗`, tell the user: "Matter workspaces are off — you're configured as an in-house practice with one client, so the plugin works from practice-level context automatically. If you actually work across multiple clients, re-run `/privacy-legal:cold-start-interview --redo` and select a private-practice setting. Otherwise, you don't need `/matter-workspace` at all." Don't error — the disabled state is the expected one for in-house users.
2. Follow the detailed steps under `## Subcommand logic` below for the chosen subcommand.
3. Dispatch on the first token of `$ARGUMENTS`:
   - `new` → run the intake interview, write `~/.claude/plugins/config/claude-for-legal/privacy-legal/matters/<slug>/matter.md`, seed `history.md` and `notes.md`.
   - `list` → enumerate `~/.claude/plugins/config/claude-for-legal/privacy-legal/matters/*/matter.md`, print a table, mark the active matter.
   - `switch` → update the `Active matter:` line in the practice-level CLAUDE.md.
   - `close` → move `~/.claude/plugins/config/claude-for-legal/privacy-legal/matters/<slug>/` to `~/.claude/plugins/config/claude-for-legal/privacy-legal/matters/_archived/<slug>/`, log the close date in `history.md`.
   - `none` → set `Active matter:` to `none — practice-level context only`.
4. Show the user what will change and get confirmation before writing.
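
The gate and dispatch in steps 1 and 3 can be sketched as follows. This is a minimal sketch, not the plugin's implementation: the function names are hypothetical.

```python
from typing import Optional

SUBCOMMANDS = {"new", "list", "switch", "close", "none"}
NEEDS_SLUG = {"new", "switch", "close"}


def workspaces_enabled(enabled: str) -> bool:
    """Hypothetical helper: False if the `Enabled` value is ✗."""
    return enabled.strip() != "✗"


def parse_arguments(arguments: str) -> tuple[str, Optional[str]]:
    """Hypothetical helper: split the arguments into (subcommand, slug)."""
    tokens = arguments.split()
    if not tokens or tokens[0] not in SUBCOMMANDS:
        raise ValueError("usage: <new | list | switch | close | none> [slug]")
    command = tokens[0]
    slug = tokens[1] if len(tokens) > 1 else None
    # list and none take no slug; the other three cannot proceed without one.
    if command in NEEDS_SLUG and slug is None:
        raise ValueError(f"{command} needs a slug")
    return command, slug
```

`workspaces_enabled` returns a boolean instead of raising, because the disabled state is normal and calls for an explanation, not an error.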

## Notes

- A skill working in one matter never reads another matter's files unless `Cross-matter context` is `on` in the practice-level CLAUDE.md and the user explicitly asks for a cross-matter view.
- Archiving is not deletion — closed matters remain readable for retention/conflicts purposes.
- Slugs are lowercase with hyphens. If a slug is reused across archived and active, the archived one is preserved under `_archived/<slug>/`.

---

# Matter Workspace

Multi-client practitioners (private practice: solo, small firm, large firm) work across many matters. Context from one must not leak into another. This skill is the thin file-management layer that enforces that separation.

**Default state is off.** In-house users never need this skill; they run at practice-level only. Matter workspaces turn on at cold-start for private-practice users, or by editing `## Matter workspaces` in the practice-level CLAUDE.md. If `Enabled` is `✗`, no subcommand runs; the workflow above explains the disabled state and suggests `/privacy-legal:cold-start-interview --redo` for users who actually need matter isolation.

## Storage layout

All matter data lives under:

```
~/.claude/plugins/config/claude-for-legal/privacy-legal/
├── CLAUDE.md                       # practice-level practice profile
└── matters/
    ├── <slug>/
    │   ├── matter.md               # client, counterparty, matter type, key facts, overrides
    │   ├── history.md              # dated log of events, decisions, drafts, reviews
    │   ├── notes.md                # free-form working notes
    │   └── outputs/                # skill outputs for this matter (optional subfolder)
    └── _archived/
        └── <slug>/                 # closed matters — readable but not active
```

Slugs are lowercase with hyphens. Examples: `acme-msa-2026`, `zenith-renewal`, `vendor-xyz-nda`.
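
A minimal sketch of that rule, assuming digits are allowed (as in `acme-msa-2026`) and that hyphens only separate non-empty groups. The name `is_valid_slug` is hypothetical.

```python
import re

# Assumption: groups of lowercase letters or digits joined by single hyphens.
SLUG = re.compile(r"[a-z0-9]+(?:-[a-z0-9]+)*")


def is_valid_slug(slug: str) -> bool:
    """Hypothetical helper: True only if the whole string matches the pattern."""
    return SLUG.fullmatch(slug) is not None
```

Because a slug becomes a folder name, this pattern also rejects `_archived` and anything containing `/` or `..`.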

## Active matter is in the practice CLAUDE.md

The `Active matter:` line under `## Matter workspaces` in the practice-level CLAUDE.md is the single source of truth. Switching a matter edits that line. No separate state file.
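
Reading the active matter therefore means parsing one line in one section. A minimal sketch, assuming the line is unformatted (`Active matter: <slug>`) and the section ends at the next `## ` heading; `active_matter` is a hypothetical name.

```python
import re
from typing import Optional


def active_matter(claude_md: str) -> Optional[str]:
    """Hypothetical helper: return the active slug, or None when detached."""
    # Capture only the body of "## Matter workspaces", up to the next "## ".
    section = re.search(
        r"^## Matter workspaces[ \t]*$(.*?)(?=^## |\Z)",
        claude_md,
        re.MULTILINE | re.DOTALL,
    )
    if section is None:
        return None
    # Assumption: the line has no bold or list markup in front of it.
    line = re.search(r"^Active matter:[ \t]*(\S+)", section.group(1), re.MULTILINE)
    # The detached value starts with the word "none".
    if line is None or line.group(1) == "none":
        return None
    return line.group(1)
```

Under this reading, a matter whose slug is literally `none` would look detached, so that slug is best avoided.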

## Subcommand logic

### `new <slug>`

1. Confirm that neither `matters/<slug>/` nor `matters/_archived/<slug>/` exists. If either does, ask the user to pick a different slug.
2. Run the intake interview:
   - **Client** (the party we represent, or the internal business unit if in-house)
   - **Counterparty** (the other side — may be multiple)
   - **Matter type** (read the plugin's practice profile for typical categories; for privacy-legal: PIA (processing activity) | DPA review | DSAR | regulator inquiry | transfer-mechanism review | incident | other)
   - **Confidentiality level** (standard | heightened | clean-team — heightened prompts extra care in cross-matter settings)
   - **Key facts** (2–5 sentences: what this matter is about, who the stakeholders are, what's at stake)
   - **Matter-specific overrides to the practice playbook** (e.g., "client requires a 24-month limitation-of-liability (LoL) cap, not 12", "counterparty is a strategic partner, so use a relationship-preserving tone")
   - **Related matters** (slugs of any connected matters)
3. Write `matters/<slug>/matter.md` using the template below.
4. Seed `matters/<slug>/history.md` with a single "Opened" entry.
5. Create an empty `matters/<slug>/notes.md`.
6. Do **not** auto-switch to the new matter. Ask: "Want to switch to `<slug>` now? (`/privacy-legal:matter-workspace switch <slug>`)"
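
The file-handling steps above (everything except the interview) can be sketched as follows. `create_matter` and its parameters are hypothetical: `root` stands for the plugin's config directory, `matter_md` for the already filled-in template, and `title` for the client name plus short description.

```python
from datetime import date
from pathlib import Path


def create_matter(root: Path, slug: str, title: str, matter_md: str) -> Path:
    """Hypothetical helper: create the matter folder and its three files."""
    matters = root / "matters"
    folder = matters / slug
    # Step 1: the slug must be unused among active and archived matters.
    if folder.exists() or (matters / "_archived" / slug).exists():
        raise FileExistsError(f"slug already used: {slug}")

    folder.mkdir(parents=True)
    # Step 3. Assumption: the intake answers are already merged into matter_md.
    (folder / "matter.md").write_text(matter_md, encoding="utf-8")
    # Step 4: seed the log with a single "opened" entry.
    history = (
        f"# History: {title}\n\n"
        "Append-only event log. Most recent at top.\n\n"
        "---\n\n"
        f"## {date.today().isoformat()} \u2014 Matter opened\n\n"
        f"Intake completed. Slug: `{slug}`. Status: active.\n"
    )
    (folder / "history.md").write_text(history, encoding="utf-8")
    # Step 5: empty notes file.
    (folder / "notes.md").touch()
    # Step 6: CLAUDE.md is left alone, so the active matter does not change.
    return folder
```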

### `list`

Enumerate `matters/*/matter.md`. Read each file's front-matter or first few lines to extract status. Print a table:

| Slug | Client | Matter type | Status | Opened | Active |
|---|---|---|---|---|---|

Mark the currently active matter with `*` in the Active column. List matters in `_archived/*` under a separate "Archived" heading if any exist.
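
A minimal sketch of the listing, assuming each `matter.md` follows the template in this file. The helper names and the `### Archived` heading level are hypothetical choices.

```python
import re
from pathlib import Path
from typing import Optional

HEADER = (
    "| Slug | Client | Matter type | Status | Opened | Active |\n"
    "|---|---|---|---|---|---|"
)


def field(text: str, pattern: str) -> str:
    """Return the first capture group, or an empty cell if nothing matches."""
    match = re.search(pattern, text, re.MULTILINE)
    return match.group(1).strip() if match else ""


def matter_rows(folder: Path, active: Optional[str]) -> list[str]:
    """Hypothetical helper: one table row per <folder>/<slug>/matter.md."""
    rows = []
    for path in sorted(folder.glob("*/matter.md")):
        text = path.read_text(encoding="utf-8")
        slug = path.parent.name
        # Assumption: field labels match the matter.md template exactly.
        cells = [
            slug,
            field(text, r"^\*\*Client:\*\*(.*)$"),
            field(text, r"^## Matter type\s+(.*)$"),  # first line under the heading
            field(text, r"^\*\*Status:\*\*(.*)$"),
            field(text, r"^\*\*Opened:\*\*(.*)$"),
            "*" if slug == active else "",
        ]
        rows.append("| " + " | ".join(cells) + " |")
    return rows


def list_matters(root: Path, active: Optional[str]) -> str:
    """Hypothetical helper: main table, plus an archived table if needed."""
    matters = root / "matters"
    lines = [HEADER, *matter_rows(matters, active)]
    archived = matter_rows(matters / "_archived", None)  # never active
    if archived:
        lines += ["", "### Archived", "", HEADER, *archived]
    return "\n".join(lines)
```

The glob `*/matter.md` goes only one level deep, so archived matters (two levels down) stay out of the first table.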

### `switch <slug>`

1. Confirm `matters/<slug>/matter.md` exists. If not, offer `/privacy-legal:matter-workspace new <slug>`.
2. Edit the `Active matter:` line in the practice-level CLAUDE.md to `Active matter: <slug>`.
3. Show the user the `matter.md` summary so they can confirm they're on the right matter.
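
These steps can be sketched as follows, assuming `Active matter:` is a plain line that appears once in CLAUDE.md. `switch_matter` is a hypothetical name, and it returns the full `matter.md` text for the caller to summarize.

```python
import re
from pathlib import Path


def switch_matter(root: Path, slug: str) -> str:
    """Hypothetical helper: point the profile at slug, return its matter.md."""
    matter = root / "matters" / slug / "matter.md"
    # Step 1: archived matters live under _archived/, so they fail this check.
    if not matter.is_file():
        raise FileNotFoundError(f"no open matter named {slug}")

    # Step 2. Assumption: one unformatted "Active matter:" line in the profile.
    profile = root / "CLAUDE.md"
    text, count = re.subn(
        r"^Active matter:.*$",
        lambda _: f"Active matter: {slug}",
        profile.read_text(encoding="utf-8"),
        count=1,
        flags=re.MULTILINE,
    )
    if count == 0:
        raise ValueError("CLAUDE.md has no 'Active matter:' line")
    profile.write_text(text, encoding="utf-8")

    # Step 3: hand back the matter file for the user to confirm against.
    return matter.read_text(encoding="utf-8")
```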

### `close <slug>`

1. Confirm `matters/<slug>/` exists.
2. Add a "Closed" entry with today's date above the existing entries in `matters/<slug>/history.md` (the log keeps the most recent entry at the top).
3. Move `matters/<slug>/` → `matters/_archived/<slug>/`.
4. If the closed matter was the active matter, set `Active matter:` to `none — practice-level context only`.
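
A minimal sketch of the close sequence. `close_matter` and the "Matter closed" wording are hypothetical; it assumes `history.md` keeps its entries, newest first, below the `---` rule from the seed, and that `Active matter:` is a plain line.

```python
import re
from datetime import date
from pathlib import Path

DETACHED = "Active matter: none \u2014 practice-level context only"


def close_matter(root: Path, slug: str) -> Path:
    """Hypothetical helper: log the close, archive the folder, detach if active."""
    source = root / "matters" / slug
    target = root / "matters" / "_archived" / slug
    if not source.is_dir():
        raise FileNotFoundError(f"no open matter named {slug}")
    if target.exists():
        raise FileExistsError(f"refusing to overwrite archived matter {slug}")

    # Assumption: entries start after the first "---"; insert the new one there.
    history = source / "history.md"
    head, rule, entries = history.read_text(encoding="utf-8").partition("\n---\n")
    entry = f"\n## {date.today().isoformat()} \u2014 Matter closed\n"
    history.write_text(head + rule + entry + entries, encoding="utf-8")

    # Move the folder; nothing is deleted.
    target.parent.mkdir(exist_ok=True)
    source.rename(target)

    # The pattern only matches when the closed matter is the active one.
    profile = root / "CLAUDE.md"
    text = re.sub(
        rf"^Active matter: {re.escape(slug)}[ \t]*$",
        DETACHED,
        profile.read_text(encoding="utf-8"),
        flags=re.MULTILINE,
    )
    profile.write_text(text, encoding="utf-8")
    return target
```

Like the steps, the sketch leaves the `**Status:**` line in `matter.md` untouched; the folder's location under `_archived/` and the history entry are what record the close.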

### `none`

Set `Active matter:` in the practice-level CLAUDE.md to `none — practice-level context only`. Confirm with the user.
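
One way to confirm before writing is to show the pending edit as a diff. A minimal sketch, assuming a plain `Active matter:` line; `detach` and the `confirm` callback (which stands in for asking the user) are hypothetical.

```python
import difflib
import re
from pathlib import Path
from typing import Callable

DETACHED = "Active matter: none \u2014 practice-level context only"


def detach(profile: Path, confirm: Callable[[str], bool]) -> bool:
    """Hypothetical helper: return True only if the file was rewritten."""
    before = profile.read_text(encoding="utf-8")
    # Assumption: one unformatted "Active matter:" line in the profile.
    after = re.sub(
        r"^Active matter:.*$", DETACHED, before, count=1, flags=re.MULTILINE
    )
    if after == before:
        return False  # already detached, or no such line

    diff = "".join(
        difflib.unified_diff(
            before.splitlines(keepends=True),
            after.splitlines(keepends=True),
            fromfile="CLAUDE.md (current)",
            tofile="CLAUDE.md (proposed)",
        )
    )
    if not confirm(diff):
        return False  # declined: the file is left as it was
    profile.write_text(after, encoding="utf-8")
    return True
```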

## `matter.md` template

```markdown
[WORK-PRODUCT HEADER — per plugin config ## Outputs — differs by role; see `## Who's using this` in the practice-level CLAUDE.md]

# Matter: [Client] — [short description]

**Slug:** [slug]
**Opened:** [YYYY-MM-DD]
**Status:** active
**Confidentiality:** [standard / heightened / clean-team]

---

## Parties

**Client:** [name]
**Counterparty:** [name(s)]

## Matter type

[vendor MSA | customer agreement | NDA | SaaS subscription | amendment | renewal | other — with one-line rationale]

## Key facts

[2–5 sentences. What this matter is about. Who the stakeholders are. What's at stake. What makes it different from the default playbook.]

## Matter-specific overrides

*Any deviation from the practice-level playbook that applies to this matter and only this matter.*

- [e.g., "LoL cap: client requires 24 months, not house standard 12."]
- [e.g., "Tone: relationship-preserving — counterparty is a strategic partner."]
- [e.g., "Governing law: must be English law, not Delaware."]

## Related matters

- [slug — one line why related]

## Notes on confidentiality

[If heightened or clean-team, describe why. Who may see matter files. Whether cross-matter context is permissible even if globally on.]
```

## `history.md` seed

```markdown
# History: [Client] — [short description]

Append-only event log. Most recent at top.

---

## [YYYY-MM-DD] — Matter opened

Intake completed. Slug: `[slug]`. Status: active.
[Any initial context worth preserving beyond matter.md — e.g., "Opened in response to inbound MSA draft from [counterparty]."]
```

## Cross-matter context

The practice-level CLAUDE.md has a `Cross-matter context:` flag. When it's `off` (the default), a skill working in matter A **never reads** files in `matters/B/` for any other `B`. Period. This is the confidentiality guarantee the setting exists to provide.

When it's `on`, the default is still to load only the active matter. A skill may read files across matter folders only when the user explicitly asks it to (e.g., "compare our position on liability caps across the last five vendor matters").
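
The rule reduces to a small predicate. A minimal sketch with hypothetical names; it assumes archived matters count as other matters, and it does not model the stricter limits a matter can record under its confidentiality notes.

```python
from pathlib import Path
from typing import Optional


def may_read(
    path: Path,
    matters: Path,
    active: Optional[str],
    cross_matter_on: bool,
    user_asked: bool,
) -> bool:
    """Hypothetical helper: may a skill read path under the cross-matter rule?"""
    # Resolve first so ".." segments cannot disguise another matter's folder.
    path, matters = path.resolve(), matters.resolve()
    if matters not in path.parents:
        return True  # outside matters/: not governed by this flag
    if active is not None and matters / active in path.parents:
        return True  # inside the active matter
    # Assumption: everything else, including _archived/, is another matter.
    return cross_matter_on and user_asked
```

Both conditions are required for a cross-matter read: the flag alone grants nothing, and neither does a request while the flag is `off`.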

## What this skill does not do

- **Run a conflicts check.** Conflicts are the practitioner's/firm's job; the intake captures what the user declares.
- **Enforce retention.** Closing archives a matter; it does not delete. Retention policy is out of scope.
- **Auto-route outputs.** The substantive skill decides where to write; this skill tells it *which folder* is active, not what to put in it.
- **Decide whether cross-matter context is appropriate.** It reads the flag and obeys.
