---
name: pia-generation
description: >
  Generate a Privacy Impact Assessment in house format for a new feature, product,
  or processing activity, using the structure learned from your seed PIA. Use when
  the user says "write a PIA", "privacy impact assessment for", "do we need a PIA
  for this", "privacy review this feature", or describes a new data processing
  activity.
argument-hint: "[feature name or description]"
---

# /pia-generation

1. Load `~/.claude/plugins/config/claude-for-legal/privacy-legal/CLAUDE.md` → PIA house style (trigger, structure, depth, sign-off).
2. Run the workflow below.
3. Check: is a PIA actually needed? (House trigger + research the mandatory-assessment triggers for each applicable regime — cite primary sources, verify currency.)
4. Intake: ask the product-team questions. Can pull from PRD if provided.
5. Write PIA in house format. Include privacy policy consistency check.
6. Output with conditions list and named owners. Route for sign-off.

```
/privacy-legal:pia-generation "Location sharing feature"
```

```
/privacy-legal:pia-generation
PRD: [Drive link]
```

---

# PIA Generation

## Matter context

**Matter context.** Check `## Matter workspaces` in the practice-level CLAUDE.md. If `Enabled` is `✗` (the default for in-house users), skip the rest of this paragraph — skills use practice-level context and the matter machinery is invisible. If enabled and there is no active matter, ask: "Which matter is this for? Run `/privacy-legal:matter-workspace switch <slug>` or say `practice-level`." Load the active matter's `matter.md` for matter-specific context and overrides. Write outputs to the matter folder at `~/.claude/plugins/config/claude-for-legal/privacy-legal/matters/<matter-slug>/`. Never read another matter's files unless `Cross-matter context` is `on`.
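
The branching in this paragraph can be sketched as two small functions. This is a minimal sketch, not the plugin's implementation: the names `matter_folder`, `may_read`, and `NoActiveMatter` are hypothetical, and it assumes the `Enabled` and `Cross-matter context` settings have already been parsed into booleans.

```python
from pathlib import Path
from typing import Optional

# Config root used throughout this skill (left unexpanded here).
CONFIG_ROOT = Path("~/.claude/plugins/config/claude-for-legal/privacy-legal")


class NoActiveMatter(Exception):
    """Hypothetical signal: stop and ask the user which matter this is for."""


def matter_folder(enabled: bool, active_slug: Optional[str]) -> Optional[Path]:
    """Return the matter's output folder, or None for practice-level work."""
    if not enabled:
        return None  # matter workspaces are off: use practice-level context
    if not active_slug:
        raise NoActiveMatter("Which matter is this for?")
    if active_slug == "practice-level":
        return None  # the user explicitly chose practice-level
    return CONFIG_ROOT / "matters" / active_slug


def may_read(target_slug: str, active_slug: str, cross_matter_on: bool) -> bool:
    """Another matter's files are readable only when cross-matter context is on."""
    return target_slug == active_slug or cross_matter_on
```

Raising instead of defaulting keeps an output from landing in the wrong matter folder when no matter is active.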

---

## Destination check

Before producing output, check where it's going. If the user has named a destination (a channel, a distribution list, a counterparty, "everyone"), ask whether it's inside the privilege circle. Public channels, company-wide lists, counterparty/opposing counsel, vendors, and clients (for work product) waive the protection. When the destination looks outside the circle, flag it and offer (a) the privileged version for legal only, (b) a sanitized version for the broader channel, or (c) both — don't silently apply a privileged header and then help paste it somewhere the header won't protect it. See the canonical `## Shared guardrails → Destination check` in this plugin's CLAUDE.md.
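
As a rough sketch of that check, assuming the destination has already been classified into a short label: the labels, the `destination_options` name, and the choice to treat any unrecognized destination as outside the circle are assumptions for illustration, and the canonical guardrail controls.

```python
from typing import List, Optional

# Hypothetical label for the one destination assumed to be inside the circle.
INSIDE_CIRCLE = {"legal-only"}

OPTIONS = [
    "(a) privileged version for legal only",
    "(b) sanitized version for the broader channel",
    "(c) both",
]


def destination_options(destination: Optional[str]) -> List[str]:
    """Return the choices to offer the user; an empty list means nothing to flag."""
    if destination is None:
        return []  # no destination was named
    if destination in INSIDE_CIRCLE:
        return []
    # Assumption: anything not known to be inside the circle gets flagged.
    return list(OPTIONS)
```

An allow-list is used rather than a list of risky destinations so that an unfamiliar channel prompts a question instead of passing silently.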

## Purpose

A PIA is a conversation with the product team, captured. It asks: what data, why, how long, who sees it, what could go wrong. This skill structures that conversation and writes the output in this team's format — the one learned from the seed PIA during cold-start.

## Jurisdiction assumption

This assessment assumes the jurisdictional scope specified in your configuration. Privacy rules, assessment triggers, and lawful bases vary materially by jurisdiction (GDPR vs. state consumer privacy laws vs. sectoral). If the processing activity, controller, or affected data subjects fall under a different jurisdiction, this analysis may not apply as written.

## Load prior context on this feature / activity

Before writing a new PIA, check the outputs folder for prior work on the same feature, processing activity, or counterparty. Read `~/.claude/plugins/config/claude-for-legal/privacy-legal/CLAUDE.md` → `## Outputs` for the path. Scan for:

- **Prior `use-case-triage` results** covering this activity — the triage's risk rating, mandatory conditions, and called-out concerns are the entry point for the PIA.
- **Prior `pia-generation` outputs** for the same or an overlapping activity — a superseding PIA should reconcile (what changed, what carried over). A PIA that silently produces different conclusions than a prior PIA on the same activity is a contradiction a reviewing attorney cannot see.
- **Prior `dpa-review` outputs** for vendors in scope — the DPA review's findings inform the PIA's analysis of subprocessor / cross-border / retention risk.

If a prior output is found, cite it in the PIA:

> "Prior triage ([date]) rated this [risk level] and required [conditions]. This PIA builds on that finding — [which conditions are satisfied, which remain, which are re-scoped]."

If a prior PIA exists:

> "This PIA supersedes the [date] PIA because [reason: scope change, new data category, vendor change, regulatory change]. Conclusions carried over: [X]. Conclusions revised: [Y, because Z]."

**Carry severity from upstream as a floor** per the cross-skill severity floor rule in `~/.claude/plugins/config/claude-for-legal/privacy-legal/CLAUDE.md` → `## Shared guardrails`. If a `use-case-triage` rated the activity high-risk, the PIA cannot conclude low-risk without stating what changed and why.
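
A minimal sketch of the floor rule, using the canonical Low / Medium / High / Blocking scale in `## Shared guardrails`. `Risk` and `apply_floor` are hypothetical names, and the full rule in `## Shared guardrails` may have details this omits.

```python
from enum import IntEnum
from typing import Sequence


class Risk(IntEnum):
    # Canonical scale: any plugin-specific scale maps to this one; round up where ambiguous.
    LOW = 1
    MEDIUM = 2
    HIGH = 3
    BLOCKING = 4


def apply_floor(proposed: Risk, upstream: Sequence[Risk], reason: str = "") -> Risk:
    """Keep the highest upstream rating unless a reason for lowering it is stated."""
    if not upstream:
        return proposed  # cold start: no floor to carry
    floor = max(upstream)
    if proposed >= floor or reason.strip():
        return proposed  # at or above the floor, or lowered with a written reason
    return floor
```

For example, `apply_floor(Risk.LOW, [Risk.HIGH])` stays at `Risk.HIGH`. A lower rating passes only with a written reason, which then belongs in the PIA for the reviewer to see.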

If no prior output is found, say so explicitly — "No prior triage or PIA on this activity in outputs folder; this is a cold start" — so the reviewing attorney knows the check ran and didn't find anything to reconcile.
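
The scan for prior work might look like the sketch below. The keyword match and the `find_prior` and `is_cold_start` names are hypothetical.

```python
from pathlib import Path
from typing import List, Sequence


def find_prior(outputs: Path, keywords: Sequence[str]) -> List[Path]:
    """List prior outputs that mention the feature, activity, or vendor."""
    found: List[Path] = []
    for path in sorted(outputs.iterdir()):
        if not path.is_file():
            continue
        text = path.read_text(encoding="utf-8", errors="ignore").lower()
        if not any(keyword.lower() in text for keyword in keywords):
            continue  # no keyword appears in this file
        found.append(path)
    return found


def is_cold_start(found: List[Path]) -> bool:
    """True when nothing matched, so the PIA must say so explicitly."""
    return not found
```

A keyword match only surfaces candidates; each hit still has to be read to confirm it is a `use-case-triage`, `pia-generation`, or `dpa-review` output that covers the same or an overlapping activity.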

## Load house style

Read `~/.claude/plugins/config/claude-for-legal/privacy-legal/CLAUDE.md` → `## PIA house style`. That section covers:

- What triggers a PIA here (may not match regulatory DPIA triggers; some teams assess everything, others only high-risk processing)
- The structure template extracted from the seed PIA
- Typical depth
- Who signs off

If the seed PIA structure is in the config CLAUDE.md, **use it**. The point is that this PIA looks like the other PIAs this team produces, not like a generic one.
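
One way to pull a single section such as `## PIA house style` out of the config file is sketched below. The `read_section` helper is hypothetical, and it skips fenced blocks so that their own headings do not end the section.

```python
FENCE = "`" * 3  # Markdown code-fence marker


def read_section(markdown: str, title: str) -> str:
    """Return the body under '## <title>', or '' if the section is missing."""
    collected = []
    inside = False
    in_fence = False
    for line in markdown.splitlines():
        if line.lstrip().startswith(FENCE):
            # Lines inside a fenced block are not Markdown headings.
            in_fence = not in_fence
        elif not in_fence and line.startswith(("# ", "## ")):
            if inside:
                break  # the next level-1 or level-2 heading ends the section
            inside = line.strip() == f"## {title}"
            continue  # the heading line itself is not part of the body
        if inside:
            collected.append(line)
    return "\n".join(collected).strip()
```

An empty result means no seed PIA structure was captured, which is the case where the default template applies.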

## Step 0: Is a PIA needed?

Check the trigger criteria in `~/.claude/plugins/config/claude-for-legal/privacy-legal/CLAUDE.md`. That is the team's house answer.

In addition, **research the currently operative mandatory-assessment triggers** for each regime in the regulatory footprint (GDPR/UK GDPR DPIA triggers, CCPA/CPRA risk-assessment triggers, other US state data-protection assessment triggers, sectoral regimes). Cite the controlling statute, regulation, or regulator guidance with pinpoint references. Verify currency — assessment thresholds and definitions shift through new state laws, rulemaking, and enforcement guidance. Flag uncertainty rather than guess.

> **No silent supplement.** If a research query to the configured legal research tool returns few or no results for a regime's DPIA / risk-assessment triggers or lawful-basis rules, report what was found and stop. Do NOT fill the gap from web search or model knowledge without asking. Say: "The search returned [N] results from [tool]. Coverage appears thin for [regime / question]. Options: (1) broaden the search query, (2) try a different research tool, (3) search the web — results will be tagged `[web search — verify]` and should be checked against a primary source before relying, or (4) flag as unverified and stop. Which would you like?" A lawyer decides whether to accept lower-confidence sources.
>
> **Source attribution.** Tag every citation in the PIA with where it came from: `[Westlaw]`, `[regulator site]`, or the MCP tool name for citations retrieved from a legal research connector; `[web search — verify]` for web-search citations; `[model knowledge — verify]` for citations recalled from training data; `[user provided]` for citations the user supplied. Citations tagged `verify` carry higher fabrication risk and should be checked first. Never strip or collapse the tags.
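
The attribution rule lends itself to a mechanical check: reject untagged citations and put the `verify` ones first. This is a sketch, assuming each citation is a single string ending in its bracketed tag; `review_order` is a hypothetical name.

```python
import re
from typing import List, Sequence

# Assumption: the source tag is the last bracketed text in the citation string.
TAG = re.compile(r"\[([^\[\]]+)\]\s*$")


def review_order(citations: Sequence[str]) -> List[str]:
    """Return citations with 'verify'-tagged entries first; reject untagged ones."""
    keyed = []
    for citation in citations:
        match = TAG.search(citation)
        if match is None:
            raise ValueError(f"citation has no source tag: {citation}")
        needs_check = match.group(1).endswith("verify")
        keyed.append((0 if needs_check else 1, citation))
    # sorted() is stable, so original order is kept within each group.
    return [citation for _, citation in sorted(keyed, key=lambda pair: pair[0])]
```

The citations are returned unchanged, so the tags survive into the final PIA.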

Beyond statutory mandates, treat these as **strong indicators** that a PIA is worth doing even if not strictly mandatory (research whether any of them independently triggers a mandatory assessment under the applicable regime):

- New technology or novel use of existing tech
- Children's data
- Combining datasets that weren't collected together
- Data that could enable discrimination
- Processing that users wouldn't expect

If no statutory trigger applies and the house trigger also isn't met → "Doesn't look like this needs a PIA. Here's a one-paragraph note for the file explaining why, in case anyone asks."
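
Step 0 can be summarized as a small decision function. This is a sketch under stated assumptions: `pia_decision` and its return labels are hypothetical, each regime's trigger is recorded as `True`, `False`, or `None` (research came back thin), and strong indicators alone are treated as "recommended" rather than "required".

```python
from typing import Mapping, Optional, Sequence


def pia_decision(
    house_trigger: bool,
    statutory: Mapping[str, Optional[bool]],
    indicators: Sequence[str],
) -> str:
    """Map Step 0 findings to a next action (labels are illustrative)."""
    if house_trigger or any(hit is True for hit in statutory.values()):
        return "required"
    if any(hit is None for hit in statutory.values()):
        # Thin research results: ask the user rather than treat silence as "no".
        return "ask"
    if indicators:
        return "recommended"  # assumption: indicators alone do not mandate a PIA
    return "note-to-file"
```

The `None` case matters most: an unresolved regime should never collapse into "no PIA needed".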

## The intake

Before writing anything, get answers to these from the product team. Conversational is fine — this isn't a form to send them.

### What and why

- What's the feature/product/change?
- What problem does it solve for users?
- What personal data does it touch? Be specific — "user data" is not an answer. Which fields?
- Is any of it new collection, or is it all data you already have?
- What's the processing — storage, analysis, sharing, automated decisions?

### Legal basis / regime-specific checks

For each applicable regime, **research the currently operative framework** for the questions below and cite primary sources:

- Under regimes that require an identified lawful basis for processing (e.g., GDPR, UK GDPR), identify the basis for each purpose (contract / legitimate interest / consent / legal obligation / vital interests / public task / other). Research the specific requirements and any balancing-test or consent-standard expectations; cite controlling authority.
- Under regimes that regulate disclosures (e.g., CCPA/CPRA and other US state privacy laws), check whether any flow looks like a "sale," "share," or other regulated disclosure under the currently operative statutory definitions. Third-party advertising is a recurring trap — research whether it falls within the regulated category for the applicable regime.
- Under sectoral regimes (HIPAA, GLBA, COPPA, FERPA, etc.), research any regime-specific basis or disclosure rules.

Verify currency; statutory definitions and bases are amended often. Flag uncertainty for attorney verification.

### Who and where

- Who inside the company can see this data? Engineers? Support? Analysts?
- Any third parties? Vendors, partners, analytics?
- Where is it stored? Which region? New infrastructure or existing?
- How long is it kept? Is there a deletion schedule or does it live forever?

### What could go wrong

- If this data leaked, what's the harm to the person?
- Could this data be used to discriminate, even accidentally?
- Would users be surprised this is happening? (The "creepy test" — not a legal standard but a useful one.)
- Is there an opt-out? Should there be?

## Writing the PIA

**Use the seed PIA structure from the config CLAUDE.md.** If none was captured, use this default. Prepend the work-product header from `~/.claude/plugins/config/claude-for-legal/privacy-legal/CLAUDE.md` `## Outputs` (it differs by user role — see `## Who's using this`).

```markdown
[WORK-PRODUCT HEADER — per plugin config ## Outputs]

# Privacy Impact Assessment: [Feature/Product Name]

**Prepared by:** [name] | **Date:** [date] | **Status:** DRAFT / APPROVED
**Product owner:** [name] | **Privacy reviewer:** [name]

---

## Executive summary

[Two sentences: what this is, whether it's okay. E.g., "Feature X collects
location data to provide Y. Processing is consistent with existing privacy
policy commitments and uses consent as lawful basis. Two mitigations
recommended below; no blockers identified."]

**Overall risk:** [Reviewer to set: 🟢 Low / 🟡 Medium / 🟠 High / 🔴 Very high]

---

## 1. Description of processing

**What:** [the feature, in plain English]
**Data categories:** [specific fields — not "user data"]
**Data subjects:** [customers / end users / employees / etc.]
**Purpose:** [why — tie to user benefit]
**New collection?** [yes — these fields are new / no — reusing existing data]

---

## 2. Lawful basis

| Purpose | Basis | Notes |
|---|---|---|
| [purpose 1] | [Contract / LI / Consent / etc.] | [if LI: balancing test summary; if consent: how obtained] |

---

## 3. Data flow

**Collection:** [how/where data enters]
**Storage:** [system, region, encryption]
**Access:** [who, via what controls]
**Sharing:** [third parties, purpose, governed by which DPA]
**Retention:** [how long, deletion mechanism]

---

## 4. Privacy policy consistency

| Policy commitment | Consistent? | Notes |
|---|---|---|
| [commitment from config CLAUDE.md privacy policy section] | 🟢 / 🟡 | |

[If any 🟡: policy update needed before launch, or processing needs to change]

---

## 5. Risks and mitigations

| # | Risk | Likelihood | Impact | Mitigation | Status | Owner |
|---|---|---|---|---|---|---|
| 1 | [specific risk, tied to the design — not "data breach" generically] | L/M/H | L/M/H | [specific control] | Done / Planned / Gap | [name] |

**Residual risk after mitigations:** [assessment]

---

## 6. Data subject rights

| Right | Can be exercised? | How |
|---|---|---|
| Access | | |
| Deletion | | |
| Correction | | |
| Portability | | |
| Objection | | |

---

## 7. Recommendation

[APPROVED / APPROVED WITH CONDITIONS / CHANGES REQUIRED / NOT APPROVED]

**Conditions (if any):**
- [ ] [specific thing that has to happen before launch]

**Sign-off:** [name, date]
```

## Risk quality standards

Risks in a PIA should be **specific and tied to the design**, not generic. Bad risks pad the document and train readers to skim.

| Bad risk | Why bad | Better |
|---|---|---|
| "Data breach" | Applies to everything; says nothing | "Location history accessible by support staff via the admin panel without audit logging — a malicious insider could track a user undetected" |
| "Non-compliance with GDPR" | Circular — the PIA is supposed to *assess* compliance | Name the specific article and the gap |
| "Users might not like it" | Vague | "Users who opted out of marketing may still receive this because the opt-out flag isn't checked in this flow" |

Aim for 2-5 real risks, not 15 padded ones.

## Privacy policy diff

Every PIA should cross-check against the privacy policy commitments in `~/.claude/plugins/config/claude-for-legal/privacy-legal/CLAUDE.md`. The common drift:

- Policy says "we collect X, Y, Z", but the new feature collects W. Update the policy or stop collecting W.
- Policy says "we don't sell data", but the new feature shares data with an ad partner. That might be a "sale" or "share" under the CCPA.
- Policy says retention is "as long as your account is active", but the new feature keeps data after account deletion.

Flag every mismatch. Either the policy or the processing has to change before launch.
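
The three drift patterns above can be sketched as a comparison between policy commitments and feature facts. The `Policy` and `Feature` fields and the `policy_diff` name are hypothetical, and the output is a list of flags for review, not a legal conclusion (whether a flow is a "sale" still needs research).

```python
from dataclasses import dataclass
from typing import FrozenSet, List


@dataclass(frozen=True)
class Policy:
    # Hypothetical structure for commitments read from the config CLAUDE.md.
    disclosed_fields: FrozenSet[str]
    promises_no_sale: bool
    retention_ends_with_account: bool


@dataclass(frozen=True)
class Feature:
    # Hypothetical structure for answers gathered during intake.
    collected_fields: FrozenSet[str]
    shares_with_ad_partner: bool
    retains_after_deletion: bool


def policy_diff(policy: Policy, feature: Feature) -> List[str]:
    """Return one flag per mismatch between the policy and the feature."""
    # Set difference: fields the feature collects that the policy never lists.
    undisclosed = feature.collected_fields - policy.disclosed_fields
    flags = [f"undisclosed field: {name}" for name in sorted(undisclosed)]
    if policy.promises_no_sale and feature.shares_with_ad_partner:
        flags.append("possible sale/share: ad partner")
    if policy.retention_ends_with_account and feature.retains_after_deletion:
        flags.append("retention exceeds policy")
    return flags
```

Each flag maps to a 🟡 row in the privacy policy consistency table.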

## Handoff

- **To product team:** Conditions list with owners and deadlines. Not "improve security" — "add audit logging to the admin panel's location lookup, owner: [eng lead], before launch."
- **To reg-gap-analysis skill:** If the PIA uncovered a policy inconsistency, that skill tracks the policy update.
- **To the sign-off process:** Per `~/.claude/plugins/config/claude-for-legal/privacy-legal/CLAUDE.md` → who approves PIAs.
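
For the product-team handoff, a small sketch shows how each condition can be forced to carry an owner and a deadline. The `Condition` type and its checklist format are hypothetical; it can't tell whether the action is specific enough, only whether the fields are filled in.

```python
from dataclasses import dataclass


@dataclass(frozen=True)
class Condition:
    """Hypothetical record for one pre-launch condition."""

    action: str
    owner: str
    deadline: str

    def __post_init__(self) -> None:
        # Refuse to create a condition with a blank action, owner, or deadline.
        for name in ("action", "owner", "deadline"):
            if not getattr(self, name).strip():
                raise ValueError(f"condition is missing: {name}")

    def checklist_line(self) -> str:
        """Render as a Markdown checkbox for the Recommendation section."""
        return f"- [ ] {self.action}, owner: {self.owner}, {self.deadline}"
```

Validating at construction means an ownerless condition fails while the PIA is being drafted, not after it reaches the product team.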

## Gate: submitting a DPIA to a regulator

Producing an internal PIA is research and documentation. *Submitting a DPIA to a supervisory authority* — or voluntarily disclosing one to a regulator in response to an inquiry — is the consequential act.

**Before submitting a DPIA (or any equivalent impact assessment) to a regulator, supervisory authority, or enforcement body:** Read `## Who's using this` in `~/.claude/plugins/config/claude-for-legal/privacy-legal/CLAUDE.md`. If the Role is Non-lawyer, say:

> Submitting to a regulator has legal consequences — the document becomes part of the supervisory record and any material omission or error becomes enforcement exposure. Have you reviewed this with an attorney? If yes, proceed. If no, here's a brief to bring to them:
>
> [Generate a 1-page summary: regime and regulator, why a submission is being made (mandatory trigger or voluntary), the risks identified, residual risk after mitigations, any flagged uncertainty, and the three things to ask the attorney before filing.]
>
> If you need to find a licensed attorney, solicitor, barrister, or other authorised legal professional in your jurisdiction: your professional regulator's referral service is the fastest starting point (state bar in the US, SRA/Bar Standards Board in England & Wales, Law Society in Scotland/NI/Ireland/Canada/Australia, or your jurisdiction's equivalent).

Do not proceed past this gate without an explicit yes.
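
A minimal sketch of the gate, where the attorney-review question applies to the Non-lawyer role. `may_submit` is a hypothetical name, and accepting only the literal word "yes" is one strict reading of "explicit".

```python
from typing import Optional


def may_submit(role: str, answer: Optional[str]) -> bool:
    """Return True only when submission to a regulator may proceed."""
    gated = role.strip().lower() == "non-lawyer"
    if not gated:
        return True
    # Silence or a hedge such as "I think so" is not an explicit yes.
    return answer is not None and answer.strip().lower() == "yes"
```

When this returns `False`, the next step is the 1-page attorney brief, not the submission.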

## Close with the next-steps decision tree

End with the next-steps decision tree per CLAUDE.md `## Outputs`. Customize the options to what this skill just produced — the five default branches (draft the X, escalate, get more facts, watch and wait, something else) are a starting point, not a lock-in. The tree is the output; the lawyer picks.

## What this skill does not do

- It doesn't approve the processing. A human signs the PIA.
- It doesn't write a DPIA for a supervisory authority — that's a more formal document with specific regulatory requirements. This is the internal assessment.
- It doesn't design the mitigation. It describes what needs mitigating; engineering designs the fix.
