---
name: policy-monitor
description: >
  Keep the privacy policy current with practice. Two modes: a weekly sweep of saved
  PIAs, DPA reviews, triage results, and DSAR responses to find policy drift, or a
  direct query for a proposed new practice. Use when the user asks "does our policy cover this",
  "we want to start doing X — does the policy need updating", "run the policy
  monitor", "policy sweep", or wants to find where the privacy policy no longer
  matches what the team actually does.
argument-hint: "[describe a proposed new practice — or omit / use --sweep for crawl mode]"
---

# /policy-monitor

**Sweep mode** (no argument or `--sweep`):
1. Read `~/.claude/plugins/config/claude-for-legal/privacy-legal/CLAUDE.md` → outputs folder path, policy document, last sweep date.
2. Run the workflow below. Scan outputs folder for files since last sweep.
3. For each output: extract approved practices → diff against current policy commitments.
4. Classify gaps: REQUIRED (policy misrepresents current practice) vs ADVISABLE (policy silent).
5. For each gap: quote current policy, describe gap, draft suggested language.
6. Update the **Last policy sweep** date in `~/.claude/plugins/config/claude-for-legal/privacy-legal/CLAUDE.md`.

**Direct query mode** (with description argument):
1. Read `~/.claude/plugins/config/claude-for-legal/privacy-legal/CLAUDE.md` → current policy commitments + actual policy document.
2. Parse proposed practice. Diff against policy: data categories, purposes, third parties, retention, user rights, disclosure.
3. Output: covered / missing / conflicting + suggested language for each gap + timing recommendation.

**Schedule:** Set up a recurring reminder in your own scheduler (calendar, task manager, or CI) to run `/privacy-legal:policy-monitor` weekly. Scheduled execution requires a scheduled-tasks integration, which is not bundled with this plugin.

```
/privacy-legal:policy-monitor
/privacy-legal:policy-monitor "We want to start using behavioral data to personalize onboarding emails"
```

---

# Privacy Policy Monitor

## Purpose

Privacy policies drift from practice in one direction: practice moves forward,
policy stays behind. A PIA approves a new data category. A DPA is signed with a
subprocessor not listed anywhere. A triage result makes a new use case conditional
on a disclosure that the policy doesn't yet make. Months later,
someone reads the policy and it doesn't reflect what actually happens.

This skill catches the drift before it becomes a problem — either by crawling the
outputs folder weekly, or by answering the direct question: "we're about to start
doing X, what does that mean for the policy?"

The output is always the same: here's the gap, here's the suggested language.

---

## Load current state

Read `~/.claude/plugins/config/claude-for-legal/privacy-legal/CLAUDE.md`:
- `## Who we are` → `## Regulatory footprint` — the regimes in scope (GDPR, CCPA / CPRA / other state consumer privacy, GLBA, HIPAA, FERPA, COPPA, VPPA, CPNI, etc.)
- `## Privacy policy commitments` — the commitments extracted from the published policy
- `## Outputs` — outputs folder path, policy document location, last sweep date

If `## Outputs` contains `[PLACEHOLDER]`:
> "Outputs aren't configured yet. I can still run a direct-query check — describe
> what you're planning to do and I'll diff it against your current policy. To enable
> the crawl sweep, run `/privacy-legal:cold-start-interview` and provide the outputs
> folder path."

Read the actual privacy policy document from the path in `## Outputs` → **Privacy
policy document**. The commitments in the config CLAUDE.md are a summary; the actual document
is authoritative for suggesting edits.
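
The load step can be sketched as a small parser that pulls out the `## Outputs` section and checks whether the sweep is available. This is a minimal sketch that reads config fields written as `**Label:** value` lines; the helper names and the sample values are hypothetical.

```python
import re
from typing import Optional


def read_section(config: str, heading: str) -> str:
    """Return the body of a `## heading` section, up to the next `## ` heading."""
    pattern = rf"^## {re.escape(heading)}[ \t]*\n(.*?)(?=^## |\Z)"
    match = re.search(pattern, config, flags=re.MULTILINE | re.DOTALL)
    return match.group(1) if match else ""


def read_field(section: str, label: str) -> Optional[str]:
    """Return the value of a `**label:** value` line, or None."""
    match = re.search(rf"\*\*{re.escape(label)}:\*\*[ \t]*(.+)", section)
    return match.group(1).strip() if match else None


def sweep_enabled(config: str) -> bool:
    """The sweep needs a non-empty `## Outputs` section with no placeholder left in it."""
    outputs = read_section(config, "Outputs")
    return bool(outputs.strip()) and "[PLACEHOLDER]" not in outputs


# Hypothetical config excerpt, for illustration only.
CONFIG = """## Outputs
**Privacy policy document:** ~/privacy/privacy-policy.md
**Last policy sweep:** 2025-01-06

## Who's using this
"""

print(sweep_enabled(CONFIG))  # True
print(read_field(read_section(CONFIG, "Outputs"), "Last policy sweep"))  # 2025-01-06
```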

### Privacy commitments live on multiple surfaces — sweep all of them

The website privacy policy is one surface. Modern privacy programs make binding commitments in at least four more places that regulators actively scrutinize for inconsistencies:

1. **Cookie consent banners / CMPs.** The consent management platform promises specific cookie categories and purposes. If the privacy policy says "we use analytics cookies" and the CMP offers "strictly necessary only," there's a conflict. EU data protection authorities and the FTC have both enforced against CMP misconfigurations.
2. **App store privacy labels.** Apple App Privacy (the "nutrition label") and Google Data Safety are self-declared and FTC-enforceable. A company that updates its privacy policy but doesn't update its App Store label has a material, regulator-visible inconsistency. Check: when was the label last updated? Does it match the current policy's data categories, purposes, and sharing?
3. **In-product consent flows.** The actual screens where users make data-use choices (onboarding consents, settings toggles, "we've updated our policy" dialogs). The policy says what you do; the consent flow says what the user agreed to. They should match.
4. **Sector-specific notices.** GLBA privacy notices, HIPAA NPPs, FERPA directory notices, COPPA direct notices. These have their own update obligations and their own consistency requirements with the general privacy policy. (Detail below under "Sectoral notices.")

**Add fields to the practice profile for each surface's location and last-updated date.** The sweep checks each against the current policy and flags divergence: "Privacy policy updated [date]. App Store label last updated [earlier date] — may not reflect the new data category. CMP last configured [date] — verify cookie purposes match the policy."

A company with a clean privacy policy and a stale App Store label is a company with an FTC complaint waiting to happen. Sweep the surfaces, not just the document.
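
The date half of the surface check might look like the sketch below: any surface last touched before the policy, or with no date on file, gets flagged. The function name, surface labels, and dates are hypothetical.

```python
from datetime import date
from typing import Dict, List, Optional


def stale_surfaces(policy_updated: date, surfaces: Dict[str, Optional[date]]) -> List[str]:
    """Flag surfaces that predate the policy or have no recorded last-updated date."""
    flags = []
    for name, updated in surfaces.items():
        if updated is None:
            flags.append(f"{name}: no last-updated date recorded")
        elif updated < policy_updated:
            flags.append(f"{name}: last updated {updated}, before the policy ({policy_updated})")
    return flags


# Hypothetical last-updated dates, for illustration only.
SURFACES = {
    "CMP": date(2025, 3, 10),
    "App Store label": date(2024, 11, 2),
    "Onboarding consent flow": None,
}

for flag in stale_surfaces(date(2025, 3, 1), SURFACES):
    print(flag)
```

Dates are only a first filter. A surface updated after the policy can still disagree with it, so the content of each surface needs its own comparison.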

### Sectoral notices are in scope for this sweep

The website privacy policy is one notice. Federally regulated practices require a separate, sector-specific notice, and the website policy does not substitute for it. If `## Regulatory footprint` includes any of the following, the sweep diffs practice against that notice in addition to the website policy, or flags its absence if no such notice has been configured:

| Footprint entry | Sectoral notice to diff against | What to flag |
|---|---|---|
| **GLBA / Reg P** (financial institution handling NPI) | GLBA initial + annual privacy notice (12 C.F.R. Part 1016, or the functional regulator's equivalent) | Outputs implying new NPI categories, sharing with non-affiliated third parties, or changes to opt-out mechanics that the Reg P notice doesn't reflect. A DPA that sends NPI to an analytics vendor, with no matching Reg P notice update, is a gap. |
| **HIPAA** (covered entity or BA) | Notice of Privacy Practices (45 C.F.R. § 164.520) | Outputs implying new uses or disclosures, new routine categories, or changes to patient-rights mechanics. A BAA signed with a new subcontractor flowing PHI with no matching NPP refresh is a gap. |
| **FERPA** (school or school service provider) | Annual directory-information / rights notice (34 C.F.R. § 99.37) | Outputs implying new disclosure categories to service providers under the school-official exception, new directory-information elements, or changes that implicate parental-consent flow-through. |
| **COPPA** (operator of a service directed to children under 13) | Direct notice to parents + online notice (16 C.F.R. § 312.4) | Outputs implying new data categories collected from children, new third-party disclosures, or changes to the verifiable-parental-consent mechanic. |
| **VPPA / CPNI / DPPA / other sectoral** | The regime's specific notice or consent regime | Processing activities the regime restricts that aren't reflected in the configured notice. |

**If no sectoral notice is configured for a regime in the footprint**, surface this as a standing gap on every sweep, not a one-time finding. The sweep output should include:

> **Sectoral notice coverage:**
> - [regime]: [configured notice path + last updated, or "NOT CONFIGURED — flag each sweep until resolved"]

**If the sweep cannot locate the sectoral notice**, say so explicitly — do not silently default to diffing only against the website policy. A fintech DPO relying on a policy-monitor sweep that ignored GLBA would ship with an outdated regulator-facing notice and no warning. Surface the gap loudly.
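
One way to keep these cases from collapsing into silence is to give every sectoral regime in the footprint an explicit status line. A minimal sketch, assuming each configured notice is stored as a local path plus a last-updated date; the function name, the exact status wording, and the sample path are hypothetical.

```python
from pathlib import Path
from typing import Dict, Iterable, List, Tuple

# Sectoral regimes named in the table; add any other sectoral regime in the footprint.
SECTORAL = {"GLBA", "HIPAA", "FERPA", "COPPA", "VPPA", "CPNI", "DPPA"}


def notice_coverage(footprint: Iterable[str], notices: Dict[str, Tuple[str, str]]) -> List[str]:
    """Return one status line per sectoral regime. `notices` maps regime -> (path, last updated)."""
    lines = []
    for regime in footprint:
        if regime not in SECTORAL:
            continue  # Non-sectoral regimes (GDPR, CCPA) are not part of this block.
        if regime not in notices:
            status = "NOT CONFIGURED (flag each sweep until resolved)"
        else:
            path, updated = notices[regime]
            if Path(path).expanduser().is_file():
                status = f"{path}, last updated {updated}"
            else:
                status = f"CONFIGURED BUT NOT FOUND at {path}"
        lines.append(f"- {regime}: {status}")
    return lines


# Hypothetical footprint and notice path, for illustration only.
for line in notice_coverage(
    ["GDPR", "GLBA", "COPPA"],
    {"COPPA": ("notices/coppa-direct-notice.md", "2024-09-01")},
):
    print(line)
```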

**Ask the user if the footprint is ambiguous.** If `## Regulatory footprint` says "GDPR / CCPA" but the scanned outputs involve PHI, NPI, or student data categories, raise the footprint-vs-practice mismatch before proceeding: "Your footprint doesn't list [GLBA / HIPAA / FERPA / COPPA] but this sweep is looking at outputs that involve [category]. Should this regime be added to the footprint, and is there a sectoral notice to diff against?"
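
The mismatch check amounts to a lookup from data category to the regime it suggests. The sketch below assumes the scan has already normalized categories to fixed labels; the labels, the mapping, and the function name are illustrative assumptions.

```python
from typing import Dict, Set

# Assumed mapping: a category suggests a regime may apply; it does not establish that it does.
CATEGORY_TO_REGIME = {
    "PHI": "HIPAA",
    "NPI": "GLBA",
    "student data": "FERPA",
    "children's data": "COPPA",
}


def footprint_mismatches(footprint: Set[str], categories_seen: Set[str]) -> Dict[str, str]:
    """Return category -> regime for categories whose regime is missing from the footprint."""
    return {
        category: CATEGORY_TO_REGIME[category]
        for category in sorted(categories_seen)
        if category in CATEGORY_TO_REGIME and CATEGORY_TO_REGIME[category] not in footprint
    }


print(footprint_mismatches({"GDPR", "CCPA"}, {"email", "NPI"}))  # {'NPI': 'GLBA'}
```

Each entry in the result becomes a question for the user.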

---

## Mode detection

**Sweep mode:** No argument, `--sweep`, or triggered by schedule.
→ Scan the outputs folder. Diff all outputs since last sweep against current policy.

**Direct query mode:** User provides a description of a proposed new practice.
→ Diff that practice against current policy. Suggest updates.
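
Mode detection reduces to a check on the argument string. A minimal sketch, assuming a scheduled run invokes the skill with no argument or with `--sweep`; the function name is hypothetical.

```python
from typing import Optional


def detect_mode(argument: Optional[str]) -> str:
    """Empty input or `--sweep` means sweep; any other text is a proposed practice."""
    text = (argument or "").strip()
    # Assumption: scheduled runs pass nothing or `--sweep`, so they land in sweep mode.
    return "sweep" if text in ("", "--sweep") else "direct"


print(detect_mode(None))  # sweep
print(detect_mode("We want to start using behavioral data to personalize onboarding emails"))  # direct
```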

---

## Mode 1: Sweep

### Determine scope

Read `## Outputs` → **Last policy sweep** date. Scan for output files in the
outputs folder that are dated after that date. If no date is recorded, scan all
files and note: "First sweep — scanning all outputs."

If the outputs folder is empty or has no new files since the last sweep:
> "No new outputs since [last sweep date]. Policy appears current with recent
> practice. Next scheduled sweep: [date]."

Update **Last policy sweep** in `~/.claude/plugins/config/claude-for-legal/privacy-legal/CLAUDE.md` to today's date after completing the sweep.
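
Scoping can be sketched as a date filter over the folder. This assumes a file's modification time stands in for its date (a date in the filename or document header may be more reliable); the function name is hypothetical.

```python
from datetime import date
from pathlib import Path
from typing import List, Optional


def files_to_scan(folder: Path, last_sweep: Optional[date]) -> List[Path]:
    """Return output files dated after the last sweep, or every file on a first sweep."""
    files = sorted(p for p in folder.rglob("*") if p.is_file())
    if last_sweep is None:
        return files  # First sweep: no date recorded, scan everything.
    # Assumption: modification time is a usable proxy for the output's date.
    return [p for p in files if date.fromtimestamp(p.stat().st_mtime) > last_sweep]
```

Because the comparison is strictly "after" and only a date is stored, a file saved later on the same day as the previous sweep would be skipped. Using `>=` re-reads that day's files but misses nothing.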

### What to read in each output type

**PIAs (Privacy Impact Assessments):**
- Extract: data categories processed, purposes, third parties / subprocessors involved,
  retention periods, user rights implications, any conditions placed on the processing
- Flag: anything in that list not present in the current privacy policy commitments

**DPA reviews (signed or approved):**
- Extract: subprocessors added, data locations agreed to, processing purposes covered,
  any obligations to data subjects created by the DPA terms
- Flag: subprocessors not listed in the policy (if policy names them), new processing
  categories, new data locations, obligations inconsistent with policy

**Triage results (PIA REQUIRED / PROCEED outcomes):**
- Extract: what was approved, any conditions imposed that imply a public commitment
  (e.g., "disclosure to affected parties required before launch")
- Flag: approved practices not covered by policy, conditions that require policy language

**DSAR responses:**
- Extract: any new data categories surfaced that weren't in previous DSAR responses,
  any systems added to the systems list
- Flag: data categories collected but not stated in policy
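
Across all four output types, the core of the flag step is the same: items extracted from the output minus items the policy states. A minimal sketch, assuming both sides have been normalized to shared labels; the field names, function name, and sample values (including the vendor) are hypothetical.

```python
from typing import Dict, List, Set


def flag_items(
    extracted: Dict[str, Set[str]],
    policy: Dict[str, Set[str]],
    output_type: str,
    policy_names_subprocessors: bool,
) -> Dict[str, List[str]]:
    """Return, per field, the extracted items that the policy does not state."""
    flags = {}
    for field, items in extracted.items():
        # In DPA reviews, unlisted subprocessors are flagged only if the policy names subprocessors at all.
        if output_type == "DPA review" and field == "subprocessors" and not policy_names_subprocessors:
            continue
        missing = items - policy.get(field, set())
        if missing:
            flags[field] = sorted(missing)
    return flags


# Hypothetical policy summary and PIA extraction, for illustration only.
POLICY = {"data_categories": {"name", "email", "payment"}, "purposes": {"billing"}}
PIA = {
    "data_categories": {"email", "location"},
    "purposes": {"billing"},
    "subprocessors": {"ExampleAnalytics"},
}

print(flag_items(PIA, POLICY, output_type="PIA", policy_names_subprocessors=False))  # {'data_categories': ['location'], 'subprocessors': ['ExampleAnalytics']}
```

A set difference finds omissions only. Conflicts, such as a DPA obligation that is inconsistent with a policy commitment, still require reading the text.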

### Gap identification

For each flagged item, assess:

**REQUIRED update** — the policy makes a commitment that this output contradicts, or
the processing is occurring and the policy has no coverage at all. Not updating creates
a material misrepresentation.

> Example: Policy says "we collect name, email, and payment information." A PIA
> approved collection of location data. Policy says nothing about location. That's
> a REQUIRED update — you're collecting data you haven't disclosed.

**ADVISABLE update** — the policy is silent but not in conflict. The processing is
defensible without updating, but cleaner with it.

> Example: Policy says "we may share data with service providers." A DPA was signed
> with a new analytics vendor. Policy doesn't name the vendor but doesn't exclude
> them either. Advisable to add to a named subprocessor list if one is maintained.
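
The two definitions can be read as a short decision rule. This sketch assumes a reviewer has already judged whether the output contradicts the policy and how far existing language reaches; the three coverage levels and the names are illustrative assumptions.

```python
from enum import Enum


class Coverage(Enum):
    """Assumed scale for how far the existing policy language reaches."""
    NONE = "no coverage at all"
    GENERAL = "broad language applies, specifics unstated"
    SPECIFIC = "practice is already described"


def classify_gap(contradicts_policy: bool, coverage: Coverage) -> str:
    """Map a flagged item to the section of the sweep report it belongs in."""
    if contradicts_policy or coverage is Coverage.NONE:
        return "REQUIRED"
    if coverage is Coverage.GENERAL:
        return "ADVISABLE"
    return "NO ACTION"


print(classify_gap(False, Coverage.NONE))  # REQUIRED (the location-data example)
print(classify_gap(False, Coverage.GENERAL))  # ADVISABLE (the analytics-vendor example)
```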

### Sweep output format

```markdown
[WORK-PRODUCT HEADER — per plugin config ## Outputs — differs by role; see `## Who's using this`]

# Privacy Policy Monitor — Sweep Report

**Date:** [date]
**Outputs scanned:** [N files] | **New since last sweep:** [N files]
**Gaps found:** [N] REQUIRED | [N] ADVISABLE

---

## REQUIRED updates

### [Gap 1 short name]

**Source:** [filename / output type that triggered this]
**What's happening:** [plain description of the new practice]
**Current policy:** [quote the relevant section — or "No coverage"]
**Gap:** [what's missing or inconsistent]

**Suggested language:**
> *Add to [section name]:*
> "[Drafted policy text — specific, consistent with house style of the actual policy]"

---

[repeat for each REQUIRED gap]

---

## ADVISABLE updates

### [Gap name]

**Source:** [filename]
**What's happening:** [description]
**Current policy:** [quote or "Silent"]
**Suggested language:**
> *Add to / update [section]:*
> "[Drafted text]"

---

## No action needed

[List outputs scanned where no gaps were found — confirms they were reviewed]

---

## Next steps

- [ ] Review REQUIRED updates — each needs a decision before the associated
  feature/processing goes live (or immediately if already live)
- [ ] Review ADVISABLE updates — lower urgency but worth addressing at next
  policy refresh
- [ ] Next scheduled sweep: [date]
```

---

## Mode 2: Direct query

### Parse the proposed practice

Extract from the user's description:
- What data is being collected or processed?
- What's the purpose?
- Who else is involved (vendors, partners, third parties)?
- Who are the data subjects?
- Is there any automated decision-making?
- Any new disclosure to data subjects required?

If the description is vague, ask one clarifying question before proceeding. Don't
run a long intake — this mode should be fast.

### Policy diff

Check the proposed practice against every relevant section of the current policy:

| Check | Current policy says | Proposed practice | Verdict |
|---|---|---|---|
| Data categories | [what policy lists] | [new category if any] | 🟢 Covered / 🟡 Gap / 🔴 Conflict |
| Purposes | [stated purposes] | [new purpose] | 🟢 / 🟡 / 🔴 |
| Third parties / subprocessors | [stated parties] | [new party if any] | 🟢 / 🟡 / 🔴 |
| Retention | [retention commitment] | [implied retention] | 🟢 / 🟡 / 🔴 |
| User rights | [rights offered] | [any new rights implications] | 🟢 / 🟡 / 🔴 |
| Disclosure / notice | [what policy says about telling users] | [what this practice requires] | 🟢 / 🟡 / 🔴 |
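
The per-row verdicts have to roll up into a single bottom line. One plausible rule, borrowing the REQUIRED / ADVISABLE definitions from sweep mode, is sketched here; the roll-up logic, the `Row` fields, and the sample verdicts are assumptions.

```python
from dataclasses import dataclass
from typing import List


@dataclass
class Row:
    """One line of the diff table (hypothetical structure)."""
    check: str
    verdict: str  # "covered", "gap", or "conflict"
    general_language_applies: bool = False  # Only meaningful when verdict == "gap".


def bottom_line(rows: List[Row]) -> str:
    """Worst row wins: a conflict or an uncovered gap outranks a gap under general language."""
    if any(
        r.verdict == "conflict" or (r.verdict == "gap" and not r.general_language_applies)
        for r in rows
    ):
        return "POLICY UPDATE REQUIRED"
    if any(r.verdict == "gap" for r in rows):
        return "ADVISABLE"
    return "NO UPDATE NEEDED"


# Hypothetical verdicts for a proposed practice.
ROWS = [
    Row("Data categories", "covered"),
    Row("Purposes", "gap"),
    Row("Third parties / subprocessors", "gap", general_language_applies=True),
]
print(bottom_line(ROWS))  # POLICY UPDATE REQUIRED
```

A conflict can also be resolved by changing the practice instead of the policy, so the reasoning in the Resolution field matters more than the label.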

### Direct query output format

```markdown
[WORK-PRODUCT HEADER — per plugin config ## Outputs — differs by role; see `## Who's using this`]

# Privacy Policy Check: [Proposed practice in one line]

**Bottom line:** [POLICY UPDATE REQUIRED / ADVISABLE / NO UPDATE NEEDED]

---

## What's covered

[List aspects of the proposed practice already addressed by the current policy —
brief, confirms they don't need to change]

## What's missing

### [Gap 1]

**Current policy:** [quote or "Silent"]
**What's needed:** [why this gap matters — legal, reputational, or consistency reason]

**Suggested language:**
> *Add to [section]:*
> "[Drafted text]"

### [Gap 2]
[same format]

## What conflicts

### [Conflict 1 — if any]

**Current policy says:** [quote]
**Proposed practice does:** [what conflicts]
**Resolution:** [which one needs to change and why — usually the practice adjusts
to match the policy, or the policy gets updated to a defensible new position]

---

## Timing

[If any gap is REQUIRED: "Policy update should happen before this goes live."
If ADVISABLE: "Can proceed; update at next policy refresh."]
```

---

## Suggested language quality standards

Policy language should:
- Match the voice and style of the existing policy (read the actual document, not
  just the config CLAUDE.md summary, before drafting)
- Be specific enough to be meaningful but not so specific that routine changes
  break it ("service providers who assist us in operating our business" ages better
  than naming every vendor)
- Not make commitments the team can't keep (e.g., don't draft "we will never share
  location data" if the architecture has that data flowing to an analytics vendor)
- Flag where a broader policy position change might be needed, not just a
  sentence addition

When drafting, always say which section to add to. If the right section doesn't
exist, say so and suggest creating it.

---

## Schedule integration

Whenever the sweep runs, it updates `## Outputs` → **Last policy sweep** in
`~/.claude/plugins/config/claude-for-legal/privacy-legal/CLAUDE.md`, so the next sweep only looks at new files.
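
The date update can be sketched as a single-field substitution that leaves the rest of the config untouched. It assumes the field is written as a `**Last policy sweep:** value` line; that layout, the function name, and the sample dates are hypothetical.

```python
import re
from datetime import date


def set_last_sweep(config: str, today: date) -> str:
    """Return the config text with the last-sweep date replaced; fail if the field is absent."""
    updated, count = re.subn(
        r"(\*\*Last policy sweep:\*\*)[^\n]*",  # Assumed `**Label:** value` layout.
        rf"\g<1> {today.isoformat()}",
        config,
        count=1,
    )
    if count == 0:
        raise ValueError("Last policy sweep field not found")
    return updated


# Hypothetical config excerpt, for illustration only.
BEFORE = "## Outputs\n**Last policy sweep:** 2025-01-06\n"
print(set_last_sweep(BEFORE, date(2025, 1, 13)))
```

Writing the date only after the report is complete means an interrupted sweep gets retried over the same files.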

---

## Close with the next-steps decision tree

End with the next-steps decision tree per CLAUDE.md `## Outputs`. Customize the options to what this skill just produced — the five default branches (draft the X, escalate, get more facts, watch and wait, something else) are a starting point, not a lock-in. The tree is the output; the lawyer picks.

If the sweep surfaced more than ~10 drift findings, or any time the user asks: offer the dashboard (see CLAUDE.md `## Outputs → Dashboard offer for data-heavy outputs`). Shape the offer for this output — counts by surface (policy clause / PIA / DPA / triage), counts by severity, and a sortable grid of findings with source artifact and recommended remediation.
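
The trigger and the two count breakdowns might be computed as below. A minimal sketch that treats "~10" as exactly 10; the finding fields, function names, and sample findings are hypothetical.

```python
from collections import Counter
from typing import Dict, List

DASHBOARD_THRESHOLD = 10  # Assumption: the "~10" guideline read as a hard number.


def should_offer_dashboard(findings: List[Dict[str, str]], user_asked: bool = False) -> bool:
    """Offer on request, or when findings exceed the threshold."""
    return user_asked or len(findings) > DASHBOARD_THRESHOLD


def dashboard_counts(findings: List[Dict[str, str]]) -> Dict[str, Dict[str, int]]:
    """Count findings by where they came from and by severity."""
    return {
        "by_source": dict(Counter(f["source"] for f in findings)),
        "by_severity": dict(Counter(f["severity"] for f in findings)),
    }


# Hypothetical findings, for illustration only.
FINDINGS = [
    {"source": "PIA", "severity": "REQUIRED"},
    {"source": "DPA", "severity": "ADVISABLE"},
    {"source": "PIA", "severity": "ADVISABLE"},
]
print(should_offer_dashboard(FINDINGS))  # False
print(dashboard_counts(FINDINGS))
```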

## What this skill does not do

- It doesn't update the policy itself — it drafts suggested language and flags
  decisions, but a human reviews and approves every change.
- It doesn't catch regulatory changes — that's `reg-gap-analysis`. This skill
  monitors internal practice drift, not external legal changes.
- It doesn't enforce that outputs are saved — if the team isn't saving PIAs to the
  configured folder, the sweep won't find them. The direct-query mode works without
  saved outputs.
- It doesn't read email or Slack for informal decisions — only structured outputs
  saved to the configured folder.
