---
name: reg-gap-analysis
description: >
  Diff a new or changed regulation against current privacy policy and practice —
  outputs a gap list and a remediation plan with owners and dates. Use when a new
  reg drops, the user asks "does [regulation] affect us", "gap analysis for
  [state privacy law]", "compliance check against [reg]", or pastes regulatory text.
argument-hint: "[regulation name, or paste reg text/summary]"
---

# /reg-gap-analysis

1. Load `~/.claude/plugins/config/claude-for-legal/privacy-legal/CLAUDE.md` → privacy policy commitments, regulatory footprint, DSAR systems.
2. Run the workflow below (steps 3 to 6 summarize it).
3. Scope: does the regulation apply? (jurisdiction, thresholds, sector)
4. Extract requirements → diff against current state → gap list.
5. Build a prioritized remediation plan with owners and dates.
6. Save a dated doc. Even a "no gaps" result gets documented.

```
/privacy-legal:reg-gap-analysis "Colorado Privacy Act"
```

```
/privacy-legal:reg-gap-analysis
[paste guidance / reg text]
```

---

# Regulation-to-Policy Gap Analysis

## Purpose

A state passes a new privacy law. The ICO issues new guidance. The CPPA finalizes regulations. Something moves — and now you need to know what, if anything, you have to change.

This skill diffs the new requirements against what you currently do (per `~/.claude/plugins/config/claude-for-legal/privacy-legal/CLAUDE.md` → Privacy policy commitments, plus the practices documented in PIAs) and produces a gap list with a remediation plan.

## Load current state

Read `~/.claude/plugins/config/claude-for-legal/privacy-legal/CLAUDE.md`:
- `## Privacy policy commitments` — what you've publicly promised
- `## Regulatory footprint` — what already applies
- `## DSAR process` → systems list — what you actually do operationally
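
A minimal sketch of pulling those three sections out of the config text, assuming each one starts at a plain `## ` heading and runs until the next. The names `load_sections` and `missing_sections` and the sample text are hypothetical, and the sketch does not skip headings that appear inside code fences.

```python
import re

# Section names come from this skill; the parsing rule is an assumption.
WANTED = ("Privacy policy commitments", "Regulatory footprint", "DSAR process")


def load_sections(markdown: str) -> dict[str, str]:
    """Hypothetical helper: map each level-2 heading to the text under it."""
    sections: dict[str, list[str]] = {}
    current = None
    for line in markdown.splitlines():
        # "### Sub" does not match, so subsections stay inside their parent.
        match = re.match(r"##\s+(.+?)\s*$", line)
        if match:
            current = match.group(1)
            sections[current] = []
        elif current is not None:
            sections[current].append(line)
    return {name: "\n".join(body).strip() for name, body in sections.items()}


def missing_sections(sections: dict[str, str]) -> list[str]:
    """Hypothetical helper: list wanted sections that are absent or empty."""
    return [name for name in WANTED if not sections.get(name)]


# Hypothetical config text, for illustration only.
sample = "## Regulatory footprint\nGDPR\n\n## DSAR process\n### Systems\nCRM\n"
print(missing_sections(load_sections(sample)))  # ['Privacy policy commitments']
```

An empty section counts as missing here, because diffing against nothing would make every requirement look like a full gap.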

If the regulation doesn't apply to you (wrong jurisdiction, below threshold, different sector), the gap analysis is one line: "Doesn't apply. Here's why: [reason]. No action needed."

## Workflow

### Step 1: Scope the regulation

Before diffing, answer:

- **Does it apply?** Jurisdiction (do you have data subjects there?), threshold (revenue, user count, data volume), sector carve-outs
- **When?** Effective date, enforcement date (often later), any phase-in
- **What's actually new?** Many "new" state privacy laws are 90% CCPA with tweaks. Identify the delta from what you already comply with, not the full text.
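
The "does it apply?" question can be sketched as three checks in sequence. This assumes that meeting any one threshold triggers the law and that carve-outs exempt the whole entity; real statutes may combine thresholds or exempt only certain data, so read the text. All names and figures are hypothetical.

```python
from dataclasses import dataclass


@dataclass
class Regulation:  # hypothetical record
    jurisdiction: str
    thresholds: dict[str, float]
    exempt_sectors: set[str]


@dataclass
class Organization:  # hypothetical record
    jurisdictions: set[str]  # where its data subjects are
    metrics: dict[str, float]
    sector: str


def scope(reg: Regulation, org: Organization) -> tuple[str, str]:
    """Return ("yes" | "no" | "unknown", reason)."""
    if reg.jurisdiction not in org.jurisdictions:
        return "no", f"no data subjects in {reg.jurisdiction}"
    # Assumption: the carve-out is entity-level.
    if org.sector in reg.exempt_sectors:
        return "no", f"{org.sector} sector is carved out"
    if not reg.thresholds:
        return "yes", "no threshold to meet"
    # Assumption: meeting any single threshold is enough.
    met = [
        name
        for name, limit in reg.thresholds.items()
        if name in org.metrics and org.metrics[name] >= limit
    ]
    if met:
        return "yes", "meets " + ", ".join(met)
    # A missing figure is an open fact question, not a "no".
    unknown = [name for name in reg.thresholds if name not in org.metrics]
    if unknown:
        return "unknown", "need figures for " + ", ".join(unknown)
    return "no", "below every threshold"


# Invented values; not taken from any real statute.
reg = Regulation("State X", {"users": 50_000, "revenue": 10_000_000}, {"finance"})
org = Organization({"State X"}, {"users": 20_000}, "retail")
print(scope(reg, org))  # ('unknown', 'need figures for revenue')
```

The reason string on a "no" is what fills `[reason]` in the one-line "Doesn't apply" result.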

### Step 2: Extract requirements

Read the regulation (or summary/guidance). List every substantive requirement as a discrete item:

| # | Requirement | Citation | Category |
|---|---|---|---|
| 1 | [requirement as stated] | [section] | [Notice / Rights / Security / Vendor / Consent / Governance / Other] |

**Categories:**
- **Notice** — what you have to tell users (privacy policy content)
- **Rights** — what users can ask for (DSAR-adjacent)
- **Security** — technical/organizational measures
- **Vendor** — what you have to flow down to processors
- **Consent** — opt-in/opt-out mechanics
- **Governance** — DPO, impact assessments, record-keeping
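
One way to keep each requirement discrete and its category consistent is a small record type that renders to the table format. The category values come from this step; the `Requirement` type, `to_table`, and the sample row are hypothetical.

```python
from dataclasses import dataclass
from enum import Enum


class Category(Enum):
    NOTICE = "Notice"
    RIGHTS = "Rights"
    SECURITY = "Security"
    VENDOR = "Vendor"
    CONSENT = "Consent"
    GOVERNANCE = "Governance"
    OTHER = "Other"


@dataclass(frozen=True)
class Requirement:  # hypothetical record: one substantive requirement
    text: str
    citation: str
    category: Category


def to_table(requirements: list[Requirement]) -> str:
    """Render requirements as a numbered markdown table."""
    rows = ["| # | Requirement | Citation | Category |", "|---|---|---|---|"]
    for number, req in enumerate(requirements, start=1):
        # Escape pipes so quoted regulatory text cannot split a cell.
        text = req.text.replace("|", "\\|")
        rows.append(f"| {number} | {text} | {req.citation} | {req.category.value} |")
    return "\n".join(rows)


# Placeholder requirement and citation, not from a real regulation.
reqs = [Requirement("Honor opt-out requests", "[section]", Category.CONSENT)]
print(to_table(reqs))
```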

### Step 3: Diff against current state

For each requirement:

```markdown
### [Requirement #N]: [short name]

**Regulation says:** [requirement, quoted or paraphrased]

**We currently:** [what the config CLAUDE.md / privacy policy / practice shows]

**Gap:** [None | Partial | Full]

**If partial/full gap — what's missing:** [specific]

**Effort to close:** [Policy update only | Product change | Vendor renegotiation | New process]

**Risk of non-compliance:** [regulatory penalty range, enforcement likelihood, reputational harm]
```
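
The None / Partial / Full call can be made repeatable by breaking a requirement into elements and checking which ones current practice covers. A minimal sketch using set difference, assuming each element is either met or not met; `classify_gap` and the element names are hypothetical, and deciding whether an element is actually met remains a legal judgment.

```python
def classify_gap(required: set[str], current: set[str]) -> tuple[str, list[str]]:
    """Hypothetical helper: return the gap level and the missing elements."""
    # Assumption: coverage of each element is binary.
    missing = required - current
    if not missing:
        level = "None"
    elif missing == required:
        level = "Full"  # nothing required is covered today
    else:
        level = "Partial"
    return level, sorted(missing)


# Invented elements for a notice requirement.
required = {"purposes", "retention period", "appeal process"}
current = {"purposes", "retention period", "contact address"}
print(classify_gap(required, current))  # ('Partial', ['appeal process'])
```

The returned list maps to the "what's missing" field, so the gap level and its explanation cannot drift apart.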

### Step 4: Prioritize

Not every gap is equal. Sort by:

1. **Hard deadline with teeth** — effective date + active enforcement + real penalties
2. **Effort-to-impact ratio** — policy language update is cheap; product rebuild is not
3. **What you've already half-done** — if you're 80% there for GDPR, the state law delta may be small
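
These criteria can be sketched as a tuple sort key, assuming each one only breaks ties left by the one before it. The `Gap` fields, the 1 to 5 scales for impact and effort, and the sample values are hypothetical.

```python
from dataclasses import dataclass
from datetime import date
from typing import Optional


@dataclass
class Gap:  # hypothetical record
    name: str
    deadline: Optional[date]
    enforced: bool  # active enforcement
    penalties: bool  # real penalties
    impact: int  # assumed scale: 1 (low) to 5 (high)
    effort: int  # assumed scale: 1 (cheap) to 5 (rebuild)
    done: float  # fraction already in place, 0.0 to 1.0


def priority(gap: Gap) -> tuple:
    """Smaller keys sort first."""
    teeth = gap.deadline is not None and gap.enforced and gap.penalties
    return (
        not teeth,  # 1. deadlines with teeth come first...
        gap.deadline if teeth else date.max,  # ...earliest date first
        -gap.impact / gap.effort,  # 2. most impact per unit of effort
        -gap.done,  # 3. closest to finished
    )


gaps = [
    Gap("records", None, False, False, impact=3, effort=3, done=0.1),
    Gap("vendor terms", None, False, False, impact=3, effort=3, done=0.8),
    Gap("policy text", None, False, False, impact=3, effort=1, done=0.0),
    Gap("opt-out flow", date(2030, 1, 1), True, True, impact=4, effort=5, done=0.0),
]
ordered = [gap.name for gap in sorted(gaps, key=priority)]
print(ordered)  # ['opt-out flow', 'policy text', 'vendor terms', 'records']
```

Strict ordering means an expensive fix with an enforced deadline always outranks a cheap one without; a weighted score would be the alternative if that is too rigid.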

### Step 5: Remediation plan

Prepend the work-product header from `~/.claude/plugins/config/claude-for-legal/privacy-legal/CLAUDE.md` `## Outputs` (it differs by user role — see `## Who's using this`).

> **Research-connector pre-flight.** Before emitting the remediation plan, check whether a legal research connector is reachable for this session — Westlaw, an EUR-Lex / regulator-site connector, or any firm-configured research MCP. Collect this into the reviewer note per CLAUDE.md `## Outputs`: if no connector returns results in Step 2 or the Common regulation categories research step (or none is configured at run time), record it in the **Sources:** line of the reviewer note — e.g., `not connected — cites from training knowledge; the highest-fabrication items in privacy gap analyses are new state-law effective dates, enforcement-begins dates, and article/section pinpoints — spot-check those first`. Per-citation `[model knowledge — verify]` tags remain inline. Do not emit a standalone banner above the output.

```markdown
[WORK-PRODUCT HEADER — per plugin config ## Outputs]

## Remediation Plan: [Regulation name]

**Effective date:** [date]
**Enforcement begins:** [date]

### Must-do before enforcement

| Gap | Fix | Owner | Due | Status |
|---|---|---|---|---|
| [gap] | [specific fix] | [name] | [date] | [ ] |

### Should-do (lower risk, not blocking)

[same table]

### Already compliant

[list of requirements where gap = None — useful for the "we're mostly fine" message]

### Accepted gaps (risk-accepted, not fixing)

[if any — with documented rationale and who accepted the risk]
```
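
A minimal sketch of routing each requirement to one of the four plan sections. It assumes a `blocking` flag set during prioritization and refuses to mark a gap as accepted without both a rationale and a named approver; `plan_section` and its parameters are hypothetical.

```python
def plan_section(
    gap: str, blocking: bool, accepted_by: str = "", rationale: str = ""
) -> str:
    """Hypothetical helper: pick the plan section for one requirement."""
    if gap not in {"None", "Partial", "Full"}:
        raise ValueError(f"unknown gap level: {gap}")
    if gap == "None":
        return "Already compliant"
    if accepted_by or rationale:
        # Risk acceptance needs both the reason and the person on record.
        if not (accepted_by and rationale):
            raise ValueError("accepted gaps need a rationale and an approver")
        return "Accepted gaps"
    # Assumption: `blocking` means it must close before enforcement begins.
    return "Must-do before enforcement" if blocking else "Should-do"


print(plan_section("Partial", blocking=True))  # Must-do before enforcement
```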

## Common regulation categories

When scoping the delta, it helps to place the new regulation into a rough category and then research the specifics:

- **Baseline data-protection / privacy law** — broad coverage of a jurisdiction's personal data practices
- **Sector-specific overlay** — health, finance, children, education, employment, etc.
- **AI-specific regime** — transparency, impact assessments, or governance for automated decision-making
- **Data broker / ad-tech regime** — registration, opt-out, deletion mechanisms
- **Breach-notification regime** — standalone or embedded in a broader law
- **Cross-border transfer regime** — adequacy, mechanism, and assessment requirements

For each category relevant to the new regulation, **research the currently operative requirements** before drafting the gap analysis. Cite primary sources. Verify currency — new state laws come online each legislative session, and regulators issue interpretive guidance that shifts what "compliance" means for a given control. Flag uncertainty for attorney verification rather than assert a rule you haven't confirmed.

> **No silent supplement.** If a research query to the configured legal research tool (Westlaw, regulator databases, or firm platform) returns few or no results for a regulation, guidance document, or enforcement action, report what was found and stop. Do NOT fill the gap from web search or model knowledge without asking. Say: "The search returned [N] results from [tool]. Coverage appears thin for [regime / topic]. Options: (1) broaden the search query, (2) try a different research tool, (3) search the web — results will be tagged `[web search — verify]` and should be checked against the issuing authority before relying, or (4) flag as unverified and stop. Which would you like?" A lawyer decides whether to accept lower-confidence sources.
>
> **Source attribution tiering.** Tag every citation in the gap analysis with its source. For model-knowledge citations, use one of three tiers rather than a single blanket "verify" tag:
>
> - `[settled]` — stable, well-known statutory and regulatory references unlikely to have changed (e.g., GDPR Art. 33, CCPA § 1798.100, FTC Act § 5). Still verify before filing, but lower priority.
> - `[verify]` — model-knowledge citations that are real but should be verified: specific implementing regulations, agency guidance, case holdings, thresholds, effective dates, newly enacted state statutes.
> - `[verify-pinpoint]` — pinpoint citations (specific subsection letters, volume/page numbers, paragraph numbers, regulatory subpart references) carry the highest fabrication risk and should ALWAYS be verified against a primary source.
>
> Tool-retrieved citations keep their source tag (`[Westlaw]`, `[issuing authority site]`, or the MCP tool name); web-search citations remain `[web search — verify]`; user-supplied citations remain `[user provided]`. The tiering surfaces the real verification work: a reader told to verify everything equally ends up verifying nothing. Never strip or collapse the tags.
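
The tiers imply an order for checking citations, sketched here as a verification queue. Pinpoints first and `[settled]` after the other `verify` tags follows from the rules above; ranking web-search results level with `[verify]` and putting tool-retrieved and user-provided cites last are assumptions. The helper name and the bracketed placeholder citations are hypothetical.

```python
# Lower rank = check sooner.
RANK = {
    "[verify-pinpoint]": 0,
    "[verify]": 1,
    "[web search \u2014 verify]": 1,  # assumption: same rank as [verify]
    "[settled]": 2,
}
OTHER_RANK = 3  # assumption: tool-retrieved and user-provided tags go last


def verification_queue(citations: list[tuple[str, str]]) -> list[tuple[str, str]]:
    """Hypothetical helper: order (citation, tag) pairs, leaving tags intact."""
    untagged = [text for text, tag in citations if not tag]
    if untagged:
        raise ValueError(f"untagged citations: {untagged}")
    # sorted() is stable, so document order is kept within a rank.
    return sorted(citations, key=lambda pair: RANK.get(pair[1], OTHER_RANK))


cites = [
    ("GDPR Art. 33", "[settled]"),
    ("[retrieved case]", "[Westlaw]"),
    ("[subsection cite]", "[verify-pinpoint]"),
    ("[effective date]", "[verify]"),
]
for text, tag in verification_queue(cites):
    print(text, tag)
```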

## Integration with other skills

**From PIA generation:** PIAs flag privacy policy inconsistencies → those feed here as known gaps.

**To the regulatory-legal plugin (if installed):** This skill is the manual version. The monitor plugin watches feeds and triggers this analysis automatically when something changes.

## Output

Save as a dated markdown doc. The remediation plan table becomes a tracker — update status as items close.

If the gap analysis concludes "no gaps, we're compliant," still write the doc — it's useful evidence later that you looked.
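
A minimal sketch of saving the dated doc. The filename pattern and both function names are assumptions, not a convention this skill defines.

```python
import re
from datetime import date
from pathlib import Path


def doc_name(regulation: str, on: date) -> str:
    """Assumed pattern: YYYY-MM-DD-<slug>-gap-analysis.md."""
    slug = re.sub(r"[^a-z0-9]+", "-", regulation.lower()).strip("-")
    return f"{on.isoformat()}-{slug}-gap-analysis.md"


def save_analysis(folder: Path, regulation: str, body: str, on: date) -> Path:
    """Hypothetical helper: write the doc without replacing an existing one."""
    path = folder / doc_name(regulation, on)
    # Mode "x" raises FileExistsError if the file is already there.
    with path.open("x", encoding="utf-8") as handle:
        handle.write(body)
    return path


print(doc_name("Colorado Privacy Act", date(2030, 1, 15)))
# 2030-01-15-colorado-privacy-act-gap-analysis.md
```

Refusing to overwrite protects the doc's value as evidence: a rerun on the same day cannot silently replace the earlier record.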

**Close with a citation-verification note:**

> Citations in this output were generated by an AI model and have not been verified against a primary source. Before relying on any regulation, statute, guidance, or enforcement action, check it against a legal research tool (Westlaw, your firm's research platform, or the issuing authority's website) for accuracy and current status. AI-generated citations are sometimes fabricated or misquoted. Source tags on each citation (e.g., `[web search — verify]`) show where it came from; `verify` tags carry higher fabrication risk and should be checked first.

## Close with the next-steps decision tree

End with the next-steps decision tree per CLAUDE.md `## Outputs`. Customize the options to what this skill just produced — the five default branches (draft the X, escalate, get more facts, watch and wait, something else) are a starting point, not a lock-in. The tree is the output; the lawyer picks.

## What this skill does not do

- It doesn't interpret ambiguous regulatory language authoritatively. When the reg is unclear, say so: "Section X could be read as [A] or [B]. [A] is the conservative read. Suggest outside counsel if this is material."
- It doesn't track regulatory changes proactively. It runs when you point it at a change. For proactive monitoring, see the regulatory-legal plugin.
- It doesn't implement fixes. It plans them.
