---
name: use-case-triage
description: >
  Quickly determine whether a processing activity needs a PIA, a mandatory GDPR
  DPIA, or can proceed — surfaces privacy policy conflicts and routes to the right
  next step. Use when the user asks "does this need a PIA", "triage this feature",
  "privacy check on X", "is this okay from a privacy perspective", or describes a
  new data processing activity, product feature, or vendor relationship.
argument-hint: "[describe the data processing activity or feature]"
---

# /use-case-triage

1. Read `~/.claude/plugins/config/claude-for-legal/privacy-legal/CLAUDE.md`. Confirm privacy practice is configured — if not, stop and direct to setup.
2. Run the workflow below. Clarify the activity if vague.
3. House trigger check → mandatory assessment check (federal overlays first, then each regime in the footprint, including the GDPR DPIA) → privacy policy conflict check.
4. Output: classification (PROCEED / PIA REQUIRED / DPIA MANDATORY / STOP), reasoning, conditions table if required, cross-plugin handoffs.
5. Offer to continue into PIA generation if assessment is required.

```
/privacy-legal:use-case-triage "New feature that uses behavioral data to personalize content recommendations"
```

---

# Privacy Use Case Triage

## Matter context

**Matter context.** Check `## Matter workspaces` in the practice-level CLAUDE.md. If `Enabled` is `✗` (the default for in-house users), skip the rest of this paragraph — skills use practice-level context and the matter machinery is invisible. If enabled and there is no active matter, ask: "Which matter is this for? Run `/privacy-legal:matter-workspace switch <slug>` or say `practice-level`." Load the active matter's `matter.md` for matter-specific context and overrides. Write outputs to the matter folder at `~/.claude/plugins/config/claude-for-legal/privacy-legal/matters/<matter-slug>/`. Never read another matter's files unless `Cross-matter context` is `on`.
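
The matter routing above reduces to three outcomes plus one read guard. A minimal sketch, assuming the `Enabled` and `Cross-matter context` settings have already been parsed into booleans; `resolve_matter` and `may_read` are hypothetical names, not plugin commands.

```python
from pathlib import Path
from typing import Optional

# Path from the paragraph above; "~" is left unexpanded until write time.
BASE = Path("~/.claude/plugins/config/claude-for-legal/privacy-legal")


def resolve_matter(enabled: bool, active_slug: Optional[str]) -> tuple[str, Optional[Path]]:
    """Hypothetical helper: return (action, matter output folder)."""
    if not enabled:
        # Workspaces off: use practice-level context, never mention matters.
        return "practice-level", None
    if active_slug is None:
        # Workspaces on but no active matter: ask before writing anything.
        return "ask", None
    return "matter", BASE / "matters" / active_slug


def may_read(target_slug: str, active_slug: str, cross_matter_on: bool) -> bool:
    """Hypothetical guard: another matter's files need Cross-matter context on."""
    return target_slug == active_slug or cross_matter_on
```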

---

## Destination check

Before producing output, check where it's going. If the user has named a destination (a channel, a distribution list, a counterparty, "everyone"), ask whether it's inside the privilege circle. Public channels, company-wide lists, counterparty/opposing counsel, vendors, and clients (for work product) waive the protection. When the destination looks outside the circle, flag it and offer (a) the privileged version for legal only, (b) a sanitized version for the broader channel, or (c) both — don't silently apply a privileged header and then help paste it somewhere the header won't protect it. See the canonical `## Shared guardrails → Destination check` in this plugin's CLAUDE.md.
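
As a rough sketch of that check, assuming the named destination has already been mapped to one of the category labels below (the labels and `destination_check` are hypothetical; the canonical guardrail in CLAUDE.md governs):

```python
from typing import Optional

# Hypothetical labels mirroring the destinations named in the paragraph above.
LOOKS_OUTSIDE = {
    "public channel", "company-wide list", "everyone",
    "counterparty", "opposing counsel", "vendor",
}
OFFERS = ["privileged (legal only)", "sanitized (broader channel)", "both"]


def destination_check(kind: Optional[str], is_work_product: bool) -> tuple[str, list[str]]:
    """Hypothetical helper: return (action, versions to offer)."""
    if kind is None:
        return "none named", []
    if kind in LOOKS_OUTSIDE or (kind == "client" and is_work_product):
        # Looks outside the circle: flag it and let the user pick a version.
        return "flag", list(OFFERS)
    # Named but not clearly outside: ask rather than assume it is safe.
    return "ask", []
```

An unrecognized destination falls through to "ask", never to a silent privileged header.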

## Purpose

Answer the question that comes up before anyone runs a PIA: "does this thing even
need one?" And if it does, what kind, and what's blocking the way?

Privacy triage is faster than PIA generation but upstream of it. It doesn't write
the assessment — it determines whether one is needed and on what terms. The PIA
generation skill does the deep work.

The output is one of four classifications:
- **PROCEED** — No PIA needed. Standard safeguards apply.
- **PIA REQUIRED** — Assessment needed before or alongside deployment.
- **DPIA MANDATORY** — A regime-mandated data protection impact assessment is
  required (research the applicable regime's trigger and cite primary sources).
  Harder bar, DPO/GC involvement likely.
- **STOP** — Processing activity conflicts with the privacy policy or has no
  lawful basis as described. Needs redesign before proceeding.

## Jurisdiction assumption

This triage assumes the jurisdictional scope specified in your configuration. Privacy rules, assessment triggers, and lawful bases vary materially by jurisdiction (GDPR vs. state consumer privacy laws vs. sectoral). If the processing activity, controller, or affected data subjects fall under a different jurisdiction, this classification may not apply as written.

## Read the config first

Before triaging, always read `~/.claude/plugins/config/claude-for-legal/privacy-legal/CLAUDE.md`. The PIA trigger criteria, regulatory
footprint, and privacy policy commitments there are authoritative. Generic privacy
law reasoning is not a substitute for what this company has actually committed to.

If the file is missing or contains `[PLACEHOLDER]`, stop and show this setup prompt:

> I notice you haven't configured your practice profile yet — that's how I tailor the PIA trigger criteria, regulatory footprint, and privacy policy commitments to your practice.
>
> **Two choices:**
> - Run `/privacy-legal:cold-start-interview` (2 minutes) to configure your profile, then I'll triage tailored to YOUR practice.
> - Say **"provisional"** and I'll triage against generic defaults — US jurisdiction, middle risk appetite, lawyer role, no playbook — and tag every output `[PROVISIONAL — configure your profile for tailored output]` so you can see what I do before committing.

### Provisional mode

If the user says "provisional," run triage normally using these generic defaults: middle risk appetite, lawyer role, US jurisdiction (CCPA + common federal sectoral baselines), no playbook (classify from general privacy-law principles rather than matching to configured commitments). Tag the reviewer note and every finding block with `[PROVISIONAL]`. At the end of the output, append:

> "That was a generic run against default assumptions. Run `/privacy-legal:cold-start-interview` to get output calibrated to YOUR practice — your regulatory footprint, your privacy policy commitments, your risk appetite. 2 minutes."
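
The config gate and provisional tagging can be sketched as follows. The function names and dictionary keys are hypothetical, and putting the tag at the front of each block is an assumption; the default values come from the text above.

```python
from pathlib import Path
from typing import Optional

# Defaults from the text above; the key names are hypothetical.
PROVISIONAL_DEFAULTS = {
    "risk_appetite": "middle",
    "role": "lawyer",
    "jurisdiction": "US",
    "playbook": None,
}


def load_config(path: Path) -> Optional[str]:
    """Return the config text, or None if the file does not exist."""
    path = path.expanduser()
    return path.read_text(encoding="utf-8") if path.is_file() else None


def needs_setup(config_text: Optional[str]) -> bool:
    """Missing and half-filled configs are treated the same way."""
    return config_text is None or "[PLACEHOLDER]" in config_text


def tag_provisional(reviewer_note: str, findings: list[str]) -> list[str]:
    """Tag the reviewer note and every finding (prefix placement is assumed)."""
    return [f"[PROVISIONAL] {block}" for block in [reviewer_note, *findings]]
```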

---

## Triage process

### Step 1: Understand the activity

If the description is vague, ask before classifying. Get specific on:

- What data is being collected or processed? Which categories?
- Who are the data subjects — customers, employees, third parties?
- What's the purpose? What problem is this solving?
- Is this new data collection, or repurposing data you already have?
- Is a third-party vendor involved? New vendor or existing?
- Is any automated decision-making involved — does the output affect anyone?
- What's the deployment context — internal only, customer-facing, public?

"New feature" and "data processing activity" are not enough to triage accurately.
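
One way to picture "specific enough" is a completeness check over the seven questions. A minimal sketch, assuming answers are collected in a dictionary; the key names and `open_questions` are hypothetical.

```python
# Hypothetical keys, one per intake question in the list above.
INTAKE = {
    "data_categories": "What data is collected or processed?",
    "data_subjects": "Who are the data subjects?",
    "purpose": "What is the purpose?",
    "new_collection": "New collection, or repurposed data?",
    "vendor": "Is a third-party vendor involved?",
    "automated_decisions": "Is automated decision-making involved?",
    "deployment": "What is the deployment context?",
}


def open_questions(answers: dict) -> list[str]:
    """Return the questions still to ask before classifying."""
    # None, "" and [] mean unanswered; False ("no vendor") is a real answer.
    return [q for key, q in INTAKE.items() if answers.get(key) in (None, "", [])]
```

Classification waits until the returned list is empty.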

---

### Step 2: Check house triggers

Read `~/.claude/plugins/config/claude-for-legal/privacy-legal/CLAUDE.md` → `## PIA house style` → Trigger criteria. Apply them.

If the house trigger is met → at minimum **PIA REQUIRED**. Continue anyway: Steps 3
and 4 can still raise the result to DPIA MANDATORY or STOP.

If the house trigger is not met, continue to Step 3 before concluding PROCEED. Some
activities need a PIA regardless of internal policy.
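
Steps 2 through 4 each read one `##` section of the config. A small sketch of that lookup, assuming plain `##` headings and no heading-like lines inside code fences; `read_section` and the sample text are hypothetical.

```python
from typing import Optional


def read_section(markdown: str, heading: str) -> Optional[str]:
    """Return the body under '## <heading>', or None if the heading is absent."""
    body, inside = [], False
    for line in markdown.splitlines():
        if line.startswith(("# ", "## ")):
            if inside:
                break  # the next same-or-higher heading ends the section
            inside = line.startswith("## ") and line[3:].strip() == heading
        elif inside:
            body.append(line)  # '###' subsections stay in the body
    return "\n".join(body).strip() if inside else None


# Hypothetical config text, for illustration only.
SAMPLE = "## PIA house style\n### Trigger criteria\nAny new vendor\n## Outputs\nx"
house_style = read_section(SAMPLE, "PIA house style")
```

Returning None for an absent section keeps "not configured" distinct from "no triggers".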

---

### Step 3: Mandatory assessment check

**Before researching regime-specific triggers, ask the activity-based federal overlay question first.** If the processing touches a federally-regulated data category, the federal overlay is usually the controlling framework, not state privacy law, and the triage needs to surface that early rather than as an afterthought.

> **Activity-based federal overlays — ask first:**
>
> Does this processing touch:
> - **Financial account data or "nonpublic personal information" about consumers** (GLBA / Reg P — applies to financial institutions and their non-affiliated third parties; imposes substantive restrictions on sharing NPI for marketing, separate from and on top of any state privacy-law exemption)?
> - **Protected health information held by a covered entity or business associate** (HIPAA Privacy / Security Rules — substantive restrictions on use and disclosure, breach notification at 500+ records, BAA required for any vendor)?
> - **Education records held by a school or a service provider acting for a school** (FERPA — consent requirements for disclosure, directory-information carve-outs)?
> - **Data from children under 13 collected by an operator of an online service directed to children or with actual knowledge** (COPPA — parental consent, notice, deletion rights, strict limits on retention and sharing)?
> - **Another sectoral federal regime** (e.g., VPPA for video-viewing records, CPNI for carrier data, DPPA for DMV records, TCPA for SMS/call consent)?
>
> If yes to any: the federal overlay usually supplies the controlling substantive restriction, not just an exemption from a state consumer privacy law. Research and cite the specific provision before continuing. An activity that is "exempt" from CCPA under Cal. Civ. Code § 1798.145(e) because it is GLBA-covered is still subject to the GLBA restrictions (e.g., 15 U.S.C. § 6802(a)-(c) on NPI sharing). The CCPA exemption does not make the activity lawful; it just moves the governing framework to GLBA.
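
The overlay screen is a lookup from data category to the regime that must be researched. A sketch under the assumption that each "yes" has been recorded as a flag; the flag names are hypothetical, and a match only opens research, it does not decide whether the regime applies.

```python
# Hypothetical flag names mapped to the regimes listed in the overlay questions.
OVERLAYS = {
    "consumer_npi": "GLBA / Reg P",
    "phi_covered_entity": "HIPAA",
    "school_education_records": "FERPA",
    "under_13_online": "COPPA",
    "video_viewing_records": "VPPA",
    "carrier_data": "CPNI",
    "dmv_records": "DPPA",
    "sms_or_call_consent": "TCPA",
}


def overlays_to_research(flags: set[str]) -> list[str]:
    """Return every matching regime; one activity can hit several."""
    # State-law exemptions are deliberately not an input: they never clear an overlay.
    return [regime for flag, regime in OVERLAYS.items() if flag in flags]
```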

For each regime in `~/.claude/plugins/config/claude-for-legal/privacy-legal/CLAUDE.md` → `## Regulatory footprint`, **research the currently operative mandatory privacy/data-protection assessment triggers**. Cite controlling statute, regulation, or regulator guidance with pinpoint references. Note effective dates — national and state regulators publish and update trigger lists regularly; do not rely on a static checklist. Flag uncertainty for attorney verification rather than guess.

If **any** applicable regime's mandatory trigger is met → **DPIA MANDATORY** (or the equivalent regime-specific mandate), regardless of house trigger.

**Strong indicators (an assessment may not be mandatory, but run a PIA anyway):**
- New technology or novel use of existing technology
- Children's data
- Combining datasets that weren't collected together
- Data that could enable discrimination
- Processing that users would not expect
- Lookalike audiences, cross-context behavioral advertising, or other tracking-based ad-tech activity (a recurring question for consumer-facing companies that often surfaces policy-commitment conflicts and federal sectoral overlays)

One or more strong indicators with no researched mandatory trigger → escalate to **PIA REQUIRED**
(not DPIA MANDATORY) and name the indicators in the output.
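
Put together, Step 3 might look like the sketch below. It assumes the research for each regime ends in one of three states (met, not met, uncertain); that encoding and `step3_result` are hypothetical.

```python
from typing import Optional


def step3_result(
    triggers: dict[str, Optional[bool]], indicators: list[str]
) -> tuple[Optional[str], list[str]]:
    """Return (classification floor, flags for the output).

    Assumed encoding per regime: True = met, False = not met, None = uncertain.
    """
    # Uncertain research is surfaced, never guessed in either direction.
    flags = [f"attorney verification: {r}" for r, met in triggers.items() if met is None]
    if any(met is True for met in triggers.values()):
        return "DPIA MANDATORY", flags  # one regime is enough
    if indicators:
        return "PIA REQUIRED", flags + [f"strong indicator: {i}" for i in indicators]
    return None, flags  # Step 3 adds no floor; Step 4 still runs
```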

---

### Step 4: Privacy policy conflict check

Read `~/.claude/plugins/config/claude-for-legal/privacy-legal/CLAUDE.md` → `## Privacy policy commitments`. Check the proposed activity
against every stated commitment.

**Common conflicts to catch:**
- Policy says "we collect X, Y, Z" — this activity collects W. Policy update
  needed before launch, or stop collecting W.
- Policy says "we don't sell or share data with third parties" — this activity
  passes data to a vendor for their own purposes. Research whether the flow falls
  within a regulated "sale," "share," or other disclosure category under each
  applicable regime.
- Policy states retention limits — this activity retains data longer.
- Policy says "we use data only for [purpose]" — this activity uses it for a new
  purpose without fresh consent or legitimate interest assessment.
- Policy specifies user rights offered — this activity creates a new data category
  the rights process wasn't built for.

If a direct conflict exists → **STOP**. Not "proceed with caution" — the policy
conflict has to be resolved (policy update or activity redesign) before this
proceeds.
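
The five common conflicts amount to comparing the activity against the policy field by field. A minimal sketch, assuming the commitments can be reduced to the hypothetical fields below; real policy language needs a lawyer's reading, so treat each hit as a candidate conflict.

```python
from dataclasses import dataclass


@dataclass
class Policy:  # hypothetical reduction of the configured commitments
    collects: set[str]
    purposes: set[str]
    max_retention_days: int
    no_third_party_sharing: bool
    rights_process_covers: set[str]


@dataclass
class Activity:  # hypothetical reduction of the Step 1 answers
    categories: set[str]
    purpose: str
    retention_days: int
    vendor_own_purposes: bool
    fresh_basis: bool  # fresh consent or legitimate interest assessment


def candidate_conflicts(policy: Policy, act: Activity) -> list[str]:
    """Check every commitment; do not stop at the first hit."""
    hits = []
    if act.categories - policy.collects:
        hits.append("undisclosed data category")
    if policy.no_third_party_sharing and act.vendor_own_purposes:
        hits.append("third-party disclosure (research sale/share)")
    if act.retention_days > policy.max_retention_days:
        hits.append("retention exceeds limit")
    if act.purpose not in policy.purposes and not act.fresh_basis:
        hits.append("new purpose")
    if act.categories - policy.rights_process_covers:
        hits.append("rights process gap")
    return hits
```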

---

### Step 5: Classification and output
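
Steps 2 through 4 produce separate findings that collapse into one classification. A minimal sketch of the precedence, assuming STOP outranks DPIA MANDATORY when both apply (inferred from Step 4, where a conflict must be resolved before anything proceeds); `classify` and its parameters are hypothetical.

```python
from enum import Enum


class Triage(Enum):
    PROCEED = "PROCEED"
    PIA = "PIA REQUIRED"
    DPIA = "DPIA MANDATORY"
    STOP = "STOP"


def classify(
    *,
    house_trigger: bool,
    mandatory_trigger: bool,
    strong_indicator: bool,
    policy_conflict: bool,
    no_lawful_basis: bool,
) -> Triage:
    """Hypothetical helper: the most restrictive finding wins."""
    if policy_conflict or no_lawful_basis:
        return Triage.STOP  # assumption: STOP outranks a mandatory DPIA
    if mandatory_trigger:
        return Triage.DPIA  # applies regardless of the house trigger
    if house_trigger or strong_indicator:
        return Triage.PIA
    return Triage.PROCEED  # only when every earlier check came back clear
```

The lower-ranked findings still go in the output: a STOP that also met a mandatory trigger reports both.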

---

### Bottom line
[PIA required / Mandatory DPIA required / Proceed — one-sentence why]

---

**ACTIVITY:** [State the processing activity as you understand it]

**CLASSIFICATION:** [PROCEED / PIA REQUIRED / DPIA MANDATORY / STOP]

**House trigger met?** [Yes / No]
**GDPR mandatory DPIA trigger?** [Yes — [trigger] / No / N/A (GDPR not in footprint)]
**Privacy policy conflict?** [None / Yes — [specific conflict]]

**Reasoning:**
[1-3 sentences. For PROCEED: what makes it safe under current policy. For PIA/DPIA:
what creates the obligation. For STOP: which specific policy commitment or principle
is in conflict.]

---

*If PIA REQUIRED or DPIA MANDATORY — conditions before proceeding:*

| Requirement | Owner | Done? |
|---|---|---|
| [e.g., Privacy Impact Assessment — full DPIA format] | [Privacy counsel] | ☐ |
| [e.g., Legitimate interest assessment (if LI basis)] | [Privacy counsel] | ☐ |
| [e.g., DPO consultation (DPIA mandatory track)] | [DPO] | ☐ |
| [e.g., Vendor DPA in place] | [Privacy / Legal] | ☐ |
| [e.g., Privacy policy update before launch] | [Privacy counsel] | ☐ |
| [e.g., Consent mechanism built and tested] | [Product] | ☐ |
| [e.g., Data subject rights process covers new data category] | [Privacy / Product] | ☐ |

**Lawful basis (if GDPR in footprint):** [Consent / Contract / Legitimate Interest /
Legal Obligation — or "unclear — needs determination in PIA"]

**Next step — offer to continue:**

After presenting a PIA REQUIRED or DPIA MANDATORY result, always end with:

> "Want me to start the PIA now? I can run the intake questions and produce the
> assessment document without you needing to run a separate command."

If they say yes, load the `pia-generation` skill and continue in the same
conversation — pass the activity description and any triggers already identified.

If they say no, the triage result stands. The PIA can be run any time with:
`/privacy-legal:pia-generation [activity]`

---

*If STOP:*

**Conflict:** [Specific privacy policy commitment or principle in conflict]

**To proceed, one of these has to change:**
- [Option A — redesign the activity so it doesn't create the conflict]
- [Option B — update the privacy policy to cover this processing (requires review
  of whether the update is itself consistent with lawful basis)]

Don't offer a path forward if there isn't one. If the processing simply can't be
reconciled with stated commitments or lawful basis, say so.

---

### Step 6: Cross-plugin handoffs

**AI governance handoff:** If the activity involves an AI system making or
influencing decisions about individuals:

> "This activity involves AI decision-making. An AI impact assessment is likely
> required in addition to a PIA. Use `/ai-governance-legal:aia-generation [activity]`
> to run that in parallel — they're not substitutes."

**Product counsel handoff:** If this is a new product feature or launch:

> "If this is part of a product launch, loop in product counsel.
> Use `/product-legal:launch-review` — it will detect the privacy component
> and route to this plugin."

Only flag handoffs that are actually relevant. Don't append both as boilerplate.
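
The two handoffs are independent conditions, so zero, one, or both can fire. A short sketch with a hypothetical `handoffs` helper; the command strings are the ones quoted above.

```python
def handoffs(activity: str, ai_affects_individuals: bool, product_launch: bool) -> list[str]:
    """Hypothetical helper: return only the handoff commands that apply."""
    commands = []
    if ai_affects_individuals:
        # Runs in parallel with the PIA; it does not replace it.
        commands.append(f"/ai-governance-legal:aia-generation {activity}")
    if product_launch:
        commands.append("/product-legal:launch-review")
    return commands  # an empty list means no handoff text at all
```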

---

## Batch triage

If the user presents a feature list, roadmap, or backlog — summary table first,
then expand each non-PROCEED entry:

| # | Activity | Classification | Key condition / blocker |
|---|---|---|---|
| 1 | [activity] | 🟢 Proceed | — |
| 2 | [activity] | 🟡 PIA required | Lawful-basis assessment needed; vendor DPA not in place |
| 3 | [activity] | 🟠 DPIA mandatory | Large-scale special category data |
| 4 | [activity] | 🔴 Stop | Privacy policy conflict — purpose limitation |
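
A sketch of producing that summary and picking the entries to expand, assuming each item has already been triaged into an `(activity, classification, blocker)` tuple; the tuple shape and function names are hypothetical.

```python
# Labels match the table above; the tuple shape is a hypothetical convention.
LABELS = {
    "PROCEED": "🟢 Proceed",
    "PIA REQUIRED": "🟡 PIA required",
    "DPIA MANDATORY": "🟠 DPIA mandatory",
    "STOP": "🔴 Stop",
}
Item = tuple[str, str, str]  # (activity, classification, blocker)


def summary_table(items: list[Item]) -> str:
    """Render the markdown summary table in the order given."""
    rows = [
        "| # | Activity | Classification | Key condition / blocker |",
        "|---|---|---|---|",
    ]
    for n, (activity, result, blocker) in enumerate(items, start=1):
        # An empty blocker gets the same dash placeholder the table uses.
        cells = [str(n), activity, LABELS[result], blocker or "\u2014"]
        # Escape pipes so free text cannot split a cell.
        rows.append("| " + " | ".join(c.replace("|", "\\|") for c in cells) + " |")
    return "\n".join(rows)


def to_expand(items: list[Item]) -> list[Item]:
    """Every non-PROCEED entry gets the full write-up after the table."""
    return [item for item in items if item[1] != "PROCEED"]
```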

---

## Edge cases and failure modes

**"It's anonymized" doesn't automatically mean PROCEED.**
Ask how it's anonymized and whether re-identification is realistically possible
given the data set. Pseudonymized data is still personal data under GDPR.

**"We already do something similar" isn't a triage.**
Existing processing that was never assessed doesn't grandfather new processing.
If the new activity is materially different in scale, purpose, or data category,
triage it fresh.

**"Just a pilot" doesn't skip triage.**
A pilot that touches real user or employee data is subject to the same triggers.
Apply the same classification; if a PIA is required, the pilot should have one.

**"The vendor handles all the privacy."**
Vendor handles the infrastructure. You're still the controller determining the
purposes. If personal data flows to the vendor, a DPA is required and triage still
applies to the purpose.

**Inferred data and derived attributes count.**
If the activity generates inferred data about individuals (e.g., a behavioral score,
a predicted preference), treat the inferred attribute as personal data for triage
purposes. Don't let "we're just computing a score" obscure what the score represents.
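
The anonymization and inferred-data cases come down to one scoping question: does triage treat this data as personal? A minimal sketch with hypothetical labels, where an unexamined "it's anonymized" claim leads to a question rather than a PROCEED.

```python
from typing import Optional


def data_scope(kind: str, reidentifiable: Optional[bool] = None) -> str:
    """Hypothetical helper: return 'personal', 'ask', or 'not personal'.

    Assumed kinds: 'direct', 'pseudonymized', 'inferred', 'anonymized'.
    """
    if kind != "anonymized":
        # Pseudonymized, inferred, and unrecognized kinds all stay in scope.
        return "personal"
    if reidentifiable is None:
        return "ask"  # method and re-identification risk not yet examined
    return "personal" if reidentifiable else "not personal"
```

"Pilot", "the vendor handles it", and "we already do this" are intentionally not parameters: none of them changes whether the data is personal.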

## Close with the next-steps decision tree

End with the next-steps decision tree per CLAUDE.md `## Outputs`. Customize the options to what this skill just produced — the five default branches (draft the X, escalate, get more facts, watch and wait, something else) are a starting point, not a lock-in. The tree is the output; the lawyer picks.
